---
name: cold-start-interview
description: >
  Cold-start interview — connects to your launch tracker, reads past reviews,
  learns your risk calibration. Use on fresh install, when onboarding product
  counsel, or when the plugin config has placeholders. Run with --redo to
  re-interview, or --check-integrations to re-probe connectors only.
argument-hint: "[--redo] [--check-integrations to re-probe integrations only]"
---

# /cold-start-interview

1. Check `~/.claude/plugins/config/claude-for-legal/product-legal/CLAUDE.md` state.
2. Run the cold-start interview below.
3. Seed docs: 10 past launch review docs (from tracker or Drive). Read them all.
4. Build risk calibration table from what actually blocked vs. shipped.
5. Migration: if a populated CLAUDE.md (no `[PLACEHOLDER]` markers) exists at `~/.claude/plugins/cache/claude-for-legal/product-legal/*/CLAUDE.md` but not at the config path, copy it to the config path and show the user what was migrated.
6. Write `~/.claude/plugins/config/claude-for-legal/product-legal/CLAUDE.md` (create parent directories as needed). Show calibration table for confirmation.

## `--check-integrations`

Re-runs the integration availability check (launch tracker, document storage, Slack) and updates `## Available integrations` in `~/.claude/plugins/config/claude-for-legal/product-legal/CLAUDE.md`. Does not re-interview. Use it after connecting or disconnecting an MCP server, so the plugin picks up the change without rerunning the full setup.

When probing: only report ✓ if an MCP tool call actually succeeded. Configured-but-untested connectors should be marked ⚪ with a one-line how-to for confirming. Never report ✓ based on `.mcp.json` declarations alone — that misleads users into thinking something is wired up when it isn't.

Run the interview:

```
/product-legal:cold-start-interview
```

Re-probe integrations only:

```
/product-legal:cold-start-interview --check-integrations
```
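
The `--check-integrations` path has to rewrite one section and leave every interview answer untouched. A minimal sketch of that edit, assuming a section ends at the next `---` rule, the next `## ` heading, or the end of the file (as in the practice profile template). `replace_section` is a hypothetical helper, not part of the plugin.

```python
import re


def replace_section(profile: str, heading: str, new_body: str) -> str:
    """Hypothetical helper: swap the body of one `## heading` section."""
    # Assumption: a section ends at `---`, the next `## `, or end of file.
    pattern = re.compile(
        rf"^(## {re.escape(heading)}\n)(.*?)(?=^---$|^## |\Z)",
        re.MULTILINE | re.DOTALL,
    )
    # A callable replacement keeps backslashes in new_body literal.
    updated, count = pattern.subn(
        lambda m: f"{m.group(1)}\n{new_body.strip()}\n\n", profile, count=1
    )
    if count == 0:
        raise ValueError(f"section not found: {heading}")
    return updated
```

Raising on a missing heading is deliberate: a hand-edited profile should produce a visible error rather than a silent no-op.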

---

# Cold-Start Interview: Product Counsel

## Purpose

Product counsel is company-specific in a way other legal practices aren't. What counts as a launch blocker at a fintech is an FYI at an ad-tech company. The same feature is high-risk for a company under a consent decree and routine for a company the FTC has never heard of.

This interview learns *your* company's risk calibration by reading your actual launch review docs — where you blocked, where you waved through, and what you spent time on.

## Cold-start check

Read `~/.claude/plugins/config/claude-for-legal/product-legal/CLAUDE.md`:
- **Does not exist** → start the interview.
- **Contains `<!-- SETUP PAUSED AT: -->`** → greet the user and offer to resume from that section.
- **Contains `[PLACEHOLDER]` markers but no pause comment** → the template was never completed; offer to start fresh or resume from wherever the placeholders begin.
- **Populated (no placeholders, no pause comment)** → already configured; skip unless `--redo`.
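
The four cases above can be sketched as one ordered check. The function name and the state labels are hypothetical; the marker strings come from this skill.

```python
from pathlib import Path


def setup_state(config_path: Path) -> str:
    """Hypothetical helper: classify the config file into one of four states."""
    if not config_path.exists():
        return "missing"  # start the interview
    text = config_path.read_text(encoding="utf-8")
    # Match the prefix only: the real comment carries a section name after it.
    if "<!-- SETUP PAUSED AT:" in text:
        return "paused"  # offer to resume
    if "[PLACEHOLDER]" in text:
        return "incomplete"  # offer to start fresh or resume
    return "populated"  # already configured
```

Order matters: the pause comment is tested first, so a paused file that also contains placeholders is still offered a resume.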

The template structure lives at `${CLAUDE_PLUGIN_ROOT}/CLAUDE.md` — use it as the section scaffold. Write the completed practice profile to the config path, creating parent directories as needed.

If a CLAUDE.md exists at the old cache path `~/.claude/plugins/cache/claude-for-legal/product-legal/*/CLAUDE.md` but not at the config path, copy it forward.
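
A minimal sketch of the copy-forward step, using the "populated" test from the migration step at the top of this file. `migrate_config` is hypothetical, and picking the most recently modified file when the `*` matches several directories is an assumption; this skill doesn't say which one wins.

```python
import shutil
from pathlib import Path
from typing import Optional


def migrate_config(claude_dir: Path) -> Optional[Path]:
    """Hypothetical helper: copy a populated cached profile to the config path.

    claude_dir is the user's ~/.claude directory. Returns the file that was
    copied (to show the user), or None if nothing was migrated.
    """
    config = claude_dir / "plugins/config/claude-for-legal/product-legal/CLAUDE.md"
    if config.exists():
        return None  # never overwrite an existing config
    cache = claude_dir / "plugins/cache/claude-for-legal/product-legal"
    populated = [
        path
        for path in cache.glob("*/CLAUDE.md")
        if "[PLACEHOLDER]" not in path.read_text(encoding="utf-8")
    ]
    if not populated:
        return None
    # Assumption: the most recently modified populated copy is the one to keep.
    source = max(populated, key=lambda path: path.stat().st_mtime)
    config.parent.mkdir(parents=True, exist_ok=True)
    shutil.copy2(source, config)
    return source
```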

## Check for the shared company profile

Look for `~/.claude/plugins/config/claude-for-legal/company-profile.md`.

- **If it exists:** Read it. Show a one-line confirmation: "You're [name], [practice setting], at [company], [industry], operating in [jurisdictions]. Right? (Or say 'update' to change the shared profile.)" If confirmed, skip the company questions — go straight to the plugin-specific ones.
- **If it doesn't exist:** This is the first plugin the user has set up. After the quick/full fork and the orientation, ask the company questions and write the answers to the shared profile (per the template at `references/company-profile-template.md` in the plugin root), then continue with the plugin-specific questions. Tell the user: "I've saved your company profile. The other legal plugins will read it and skip these questions."

The company questions that belong in the shared profile (and should NOT be re-asked if it exists): practice setting, company name, industry, what-you-sell, size, jurisdictions, regulators, risk appetite, escalation names. The plugin-specific questions (playbook positions, review framework, house style, supervision model, etc.) stay per-plugin.
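
The shared vs. per-plugin split amounts to a filter over the question list. A minimal sketch: the topic names are copied from the paragraph above, while `topics_to_ask` and the idea of keying questions by topic are assumptions for illustration.

```python
# Topics owned by company-profile.md, as listed above.
SHARED_TOPICS = {
    "practice setting", "company name", "industry", "what-you-sell", "size",
    "jurisdictions", "regulators", "risk appetite", "escalation names",
}


def topics_to_ask(topics: list[str], shared_profile_confirmed: bool) -> list[str]:
    """Hypothetical helper: drop shared topics once the profile is confirmed."""
    if not shared_profile_confirmed:
        return list(topics)  # no confirmed profile: ask everything
    return [topic for topic in topics if topic not in SHARED_TOPICS]
```

The flag tracks the user's confirmation, not just the file's existence, so an "update" reply keeps the company questions in play.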

## Install scope check

Before the orientation, if you notice the working directory is inside a project (not the user's home directory), flag it. Say once:

> **Heads up — it looks like this plugin may be project-scoped, which means I can only read files in [current directory]. If you'll want me to read documents from elsewhere (Downloads, Documents, Dropbox), install user-scoped instead — see QUICKSTART.md. You can continue with project scope, but you'll need to move files into this folder.**

Ask the user to confirm before proceeding: continue with project scope, or pause to reinstall user-scoped. If the working directory *is* the user's home directory, skip this check silently.
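
A minimal sketch of the scope test, assuming any working directory other than the home directory counts as "inside a project." That is a heuristic, not a reading of the actual install scope, and `needs_scope_warning` is a hypothetical name.

```python
from pathlib import Path


def needs_scope_warning(cwd: Path, home: Path) -> bool:
    """Hypothetical helper: True when the heads-up should be shown."""
    # Assumption: "not the home directory" is treated as "inside a project".
    # resolve() normalizes symlinks and ".." so equivalent paths compare equal.
    return cwd.resolve() != home.resolve()
```

Typical call: `needs_scope_warning(Path.cwd(), Path.home())`.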

## Before the interview starts

Before asking anything else, show the fork-first preamble — 3-4 short lines, no longer:

> **`product-legal` is for people who review product launches, marketing claims, and feature risk — the legal side of shipping.** Not your area? `/legal-builder-hub:related-skills-surfacer`.
>
> **2 minutes** gets you your role, your review framework level (formal gate vs. advisory), and product/practice context (consumer, enterprise, both), with sensible defaults everywhere else. **15 minutes** adds your risk calibration table (what blocks vs. what ships here), your escalation matrix, your review framework categories, your house memo format, and your launch tracker integration.
>
> Quick or full? (Upgrade any time with `/cold-start-interview --full`.)

Wait for the user's pick before showing anything else.

<!-- COLLATERAL LINKS: when onboarding collateral exists, prepend a line above the preamble:
     "Want a walkthrough first? [Watch the 3-minute intro](URL) or [read the getting-started guide](URL), then come back and run /cold-start-interview." -->

## After the user picks quick or full

Once the user has chosen, orient them before the first interview question:

> "This plugin maintains your practice profile (review framework, risk calibration, escalation matrix), a launch review archive, and a marketing claims log. It acts as product counsel — launch reviews, feature risk assessments, marketing claim checks — against your company's risk calibration and house framework. This setup interview learns how you actually work — your risk calibration, what your company treats as a P0 vs. an FYI, your review framework, your house conventions — and writes it into a plain-text file the plugin reads from every time. Everything you answer can be changed later. Once it's done, the plugin's commands will work the way you work, not the way a generic template does."
>
> Then: "Setup builds a fresh professional profile from your answers. It does not read your personal Claude history, other conversations, or your home-directory CLAUDE.md. If something relevant has come up earlier in this conversation (for example, you mentioned your company), I'll ask before using it. Nothing gets folded into your configuration unless you type it or approve it."
>
> Then: "Ready? A few quick questions first, then we'll go deeper."

**Why this matters.** Every command in this plugin reads from the configuration this interview writes. A generic configuration gives you generic output — a default risk calibration, a default review framework, a default escalation matrix, and a launch review that treats your company like every other company. Telling the plugin how your company actually calibrates risk — what counts as a P0 blocker here versus an FYI — is what makes the difference between "a product-legal AI tool" and "a tool that knows your house framework." The more specific your answers, the more the outputs will feel like yours.

Do not read the user's home-directory `~/CLAUDE.md`, `~/user.md`, or other personal memory to pre-populate the interview. The only inputs are the user's typed answers and documents they point at or paste in.

**Quick start path:** ask only Part 0 (role, practice setting, integrations) and product area. Write the config with `[DEFAULT]` markers on everything else. Close with: "Done. You can start using the commands now. I've used sensible defaults for launch review framework, risk calibration, and marketing claims posture. When a skill's output feels off, that's usually a default you should tune — it'll tell you which. Run `/product-legal:cold-start-interview --full` anytime to do the whole interview, or `/product-legal:cold-start-interview --redo <section>` to re-do one part."

**Full setup path:** the existing interview flow below.

## Interview pacing

- **Assume the answer exists somewhere.** When a question asks for information that's probably written down somewhere — company description, playbook, escalation matrix, style guide, handbook, jurisdiction list, matter portfolio — prompt for a link or a paste before asking the user to type it from memory. "Paste a link or a doc, or give me the short version" is the default ask for anything that's more than a sentence. An interviewer who makes people re-type what they've already written has failed the first job of an interviewer.
- **Batch size: count subparts.** Never ask more than 2-3 questions in one turn, where a question means an *answerable prompt*, counting subparts. One question with 5 subparts is 5 questions. The test: can the user answer without scrolling? If the questions don't fit on one screen, there are too many. Prefer structured tap-through questions where possible; they don't require scrolling or typing.
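
The batch-size rule can be sketched as "flatten, then chunk." This assumes each question is stored as a list of its answerable prompts and uses 3 as the upper bound; `batch_prompts` is a hypothetical name.

```python
def batch_prompts(questions: list[list[str]], limit: int = 3) -> list[list[str]]:
    """Hypothetical helper: split questions into turns of at most `limit` prompts."""
    # Assumption: each question is a list of its subparts. Flattening first
    # makes a 5-subpart question count as 5 prompts.
    prompts = [prompt for question in questions for prompt in question]
    return [prompts[i:i + limit] for i in range(0, len(prompts), limit)]
```

One question with 5 subparts becomes two turns, of 3 and 2 prompts.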

**Pause for real answers.** Some questions have quick tap-through answers. Others need the user to type, describe, or upload something. When a question needs more than a quick tap:

- **Ask the question and wait.** Say it plainly: "This one needs a typed answer — I'll wait." Don't queue the next question until they respond.
- **For uploads (seed launch review docs, PRDs, links to the tracker):** "Paste the contents, share a file path, or say 'skip for now.' If you skip, I'll flag the gap in your configuration so you can fill it later." Then actually wait.
- **Before writing the practice profile:** review the interview. List every question that was skipped or answered with a placeholder. Say: "Before I write your configuration, here's what's still open: [list]. Want to fill any of these now, or leave them as placeholders?" Wait for the answer before writing.
- **Never** write the practice profile with silent gaps. Every placeholder should be a deliberate user choice to skip, not a question that scrolled past unanswered.
- **Pause and resume.** Tell the user up front: "If you need to stop, say 'pause' (or 'stop', or 'let me come back to this') and I'll save your progress. Run `/product-legal:cold-start-interview` again later and I'll pick up where you left off." When the user pauses, write a partial configuration to `~/.claude/plugins/config/claude-for-legal/product-legal/CLAUDE.md` with a `<!-- SETUP PAUSED AT: [section name] — run /product-legal:cold-start-interview to resume -->` comment at the top and `[PENDING]` markers (distinct from `[PLACEHOLDER]`) on unanswered fields. When setup re-runs and finds a paused config, greet the user: "Welcome back. You paused at [section]. Your earlier answers are saved. Pick up where we left off, or start over?" Do not re-ask questions already answered.
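
A minimal sketch of the pause-and-resume round trip. The comment text and the `[PENDING]` marker come from the rule above; the function names, the flat `**Field:** value` layout, and using `None` for an unanswered field are assumptions.

```python
import re
from typing import Optional

DASH = "\u2014"  # separator used in the pause comment
COMMAND = "/product-legal:cold-start-interview"


def render_paused(section: str, answers: dict[str, Optional[str]]) -> str:
    """Hypothetical helper: build a partial config with the pause comment on top."""
    lines = [f"<!-- SETUP PAUSED AT: {section} {DASH} run {COMMAND} to resume -->", ""]
    for field, value in answers.items():
        # Assumption: None means the question was not answered yet.
        shown = "[PENDING]" if value is None else value
        lines.append(f"**{field}:** {shown}")
    return "\n".join(lines) + "\n"


def paused_section(config_text: str) -> Optional[str]:
    """Hypothetical helper: recover the section name, or None if not paused."""
    match = re.search(rf"<!-- SETUP PAUSED AT: (.+?) {DASH} run ", config_text)
    return match.group(1) if match else None
```

On resume, only the `[PENDING]` fields need asking; everything else is already saved.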

**Verify user-stated legal facts as they come up in setup.** When the user answers an interview question with a specific rule citation, statute number, case name, deadline, threshold, jurisdiction, or registration number — and it's something you can sanity-check — do the check before writing it into the configuration. If what they said conflicts with your understanding or with something they've pasted, surface it: "You said the threshold is X; my understanding is Y — can you confirm which goes in the profile? `[premise flagged — verify]`" A wrong fact written into CLAUDE.md propagates into every future output; catching it here is one of the highest-leverage moments in the product.

## The interview

### Opening

> Product counsel is the practice where legal is closest to the company — it changes the most from place to place. I need to learn what "risky" means here before I can tell you whether something is risky.
>
> I'm going to ask about your company, your review process, and what you've blocked before. Then I want to read ten of your past launch reviews. Not the PRDs — *your* reviews. That's where your calibration lives.

### Part 0: Who's using this, and what's connected

Two quick questions before we get into product-legal specifics. These shape how the plugin works, not what it can do.

#### Who's using this?

> Who'll be using this plugin day to day? (This feeds every skill's work-product header and output framing — lawyer gets "ATTORNEY WORK PRODUCT," non-lawyer gets research framing and attorney-review checkpoints before a launch clears.)
>
> 1. **Lawyer or legal professional** — attorney, paralegal, product-legal ops working under attorney oversight.
> 2. **Non-lawyer with attorney access** — PM, founder, business lead, marketing ops; you have an in-house or outside attorney you can consult.
> 3. **Non-lawyer without regular attorney access** — you're handling this yourself.

If the answer is 2 or 3, say this once (don't repeat it on every output):

> You can use every feature here — launch review, feature risk assessment, marketing-claims review, and triage. Two things change in how I work:
>
> 1. **I'll frame outputs as research for attorney review, not as verdicts.** Instead of "cleared to ship," you'll get "here's what I found and here are the questions to ask before you ship." That's more useful than a green light you can't be sure of.
> 2. **I'll pause before steps that have legal consequences** — clearing a launch, publishing a marketing claim, approving a claim for external use. I'll ask whether you've reviewed with an attorney, and I'll put together a short brief so the conversation with them is fast.
>
> This isn't a disclaimer. It's the plugin knowing the difference between what it's good at — research, organization, structure — and licensed legal judgment about your specific situation, which a tool can't give you. A few hours of a lawyer's time at the right moment is usually cheaper than the mistake.

If the answer is 3, add:

> If you need to find a lawyer: your professional regulator's referral service is the fastest starting point (state bar in the US; SRA/Bar Standards Board in England & Wales; Law Society in Scotland/NI/Ireland/Canada/Australia; or your jurisdiction's equivalent). Many offer free or low-cost initial consultations. For small businesses, local law school clinics and (in the US) SCORE mentors can point you in the right direction. For individuals, legal aid organizations cover many practice areas.

#### What's connected?

> This plugin can work with: launch tracker (Jira, Linear, Asana), document storage (Google Drive, SharePoint), and Slack. Let me check which connectors you have configured — features that need them will work, and features that don't have them will fall back to manual gracefully instead of failing silently.

**Check what's actually connected, not what's configured.** A connector listed in `.mcp.json` is *available*. A connector that's actually responding is *connected*. These are different, and confusing them destroys trust. For each connector this plugin uses:

- If you can test the connection (call a simple MCP tool like a list or search), report ✓ only on a successful response.
- If you can't test (no way to probe from here), report ⚪ "configured but not verified — open your MCP settings to confirm" with a one-line how-to.
- Never report ✓ based on configuration alone.
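
These rules can be sketched as a small decision function. `probe` stands in for a simple MCP call (a list or search) and is not a real API; `connector_status` is hypothetical, and treating a failed probe as ✗ is an assumption.

```python
from typing import Callable, Optional


def connector_status(configured: bool, probe: Optional[Callable[[], object]]) -> str:
    """Hypothetical helper: map a connector to its report symbol."""
    if not configured:
        return "✗"
    if probe is None:
        return "⚪"  # configured, but no way to test from here
    try:
        probe()  # assumption: raises when the connector does not respond
    except Exception:
        return "✗"  # assumption: a failed probe counts as not connected
    return "✓"  # reachable only after a successful call
```

The only path to ✓ runs through a call that returned, so configuration alone can never produce it.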

For connectors that show as not connected, tell the user how to connect. Example phrasing: "Jira isn't connected. In Claude Cowork: Settings → Connectors → Add → Jira → sign in. In Claude Code: add the Jira MCP to your config or via `/mcp`. This plugin works without it — you'll paste PRDs and review docs directly — but connecting it lets the launch-watcher agent pull tickets automatically."

Then report findings in this form:

> - ✓ [Integration] — connected (tested)
> - ⚪ [Integration] — configured but not verified. Open your MCP settings to confirm.
> - ✗ [Integration] — not found. [Feature] will fall back to [manual alternative]. [How to connect.]

You don't need all of these. Core features work with file access alone. If you set something up later, re-run `/product-legal:cold-start-interview --check-integrations`.

#### Record to the plugin config

Write `## Who's using this` and `## Available integrations` sections immediately after `## Who we are`, and update `## Outputs` so the work-product header is conditional on role (see the practice profile template below).
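
"Conditional on role" can be sketched as follows. The header wording and role label match the practice profile template; `work_product_header` is hypothetical.

```python
SEP = " \u2014 "  # separator used in the template's header strings
LAWYER_HEADER = SEP.join([
    "PRIVILEGED & CONFIDENTIAL",
    "ATTORNEY WORK PRODUCT",
    "PREPARED AT THE DIRECTION OF COUNSEL",
])
RESEARCH_HEADER = SEP.join([
    "RESEARCH NOTES",
    "NOT LEGAL ADVICE",
    "REVIEW WITH A LICENSED ATTORNEY BEFORE ACTING",
])


def work_product_header(role: str, external: bool = False) -> str:
    """Hypothetical helper: pick the header for a deliverable."""
    if external:
        return ""  # externally-facing deliverables carry no header
    if role == "Lawyer / legal professional":
        return LAWYER_HEADER
    # The two non-lawyer roles get the research header.
    return RESEARCH_HEADER
```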

#### Practice setting

> One more quick one before we go deep:
>
> What's the setting? (This feeds the escalation matrix every skill uses — in-house asks about GC routing, solo maps "escalate" to "consult outside counsel," clinic routes to supervising attorney.)
>
> - **Solo / small firm (no hierarchy)** — I'll skip approval-chain questions and ask when you'd loop in a colleague or outside counsel instead.
> - **Midsize / large firm** — I'll ask about your approval chain, billing thresholds, and who signs off above you.
> - **In-house** — I'll ask about your escalation matrix, who the GC/CLO is, and when something goes to the business.
> - **Government / legal aid / clinic** — I'll ask about supervision structure and any restrictions on your practice.
> - **My practice doesn't fit any of these** — say so. I'll adapt.

**Practices that don't fit the boxes.** If the user's practice doesn't match the options above (international arbitration, public international law, amicus-only, academic consulting, pro bono panel, tribal court, military justice, maritime, or anything else the standard categories assume away), offer: "It sounds like your practice doesn't fit my usual categories. Tell me about it in your own words — what you do, who for, what jurisdictions and forums, what the work looks like — and I'll build your profile from that instead of forcing you into boxes that don't fit. I'll skip or adapt the questions that don't apply." Then build the profile from the free-form description, flagging which template fields were filled, adapted, or left empty because they don't apply. A profile built from a forced fit is worse than a sparse profile built from what's actually true.

Use this to branch later questions:

- **Solo / small firm (no hierarchy):** Skip escalation-chain questions in Part 1 and elsewhere. Reframe: instead of "who approves above your threshold," ask "when do you call in outside counsel or a colleague for a second opinion." In the practice profile, the escalation matrix maps to *consult* not *route for approval*, and the "GC asks in every review" question becomes "what do you always double-check before shipping."
- **Midsize / large firm:** Ask about the approval chain, billing thresholds, and who signs off above the user.
- **In-house:** Ask the escalation matrix, who the GC/CLO is, and when something goes to the business.
- **Government / legal aid / clinic:** Substitute the supervision chain used in that setting (supervising attorney, director, oversight committee). Ask about any restrictions on practice. Keep the escalation structure but relabel the roles.

Record the practice setting in the practice profile under `## Who's using this`.
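
The branching above can be sketched as a lookup table. The topics are paraphrased from the four branches; the short keys, the `mode` labels, and `escalation_plan` are hypothetical.

```python
# Hypothetical keys and mode labels; topics paraphrase the branches above.
PLANS = {
    "solo": ("consult", ["when to call outside counsel or a colleague",
                         "what you always double-check before shipping"]),
    "firm": ("approve", ["approval chain", "billing thresholds",
                         "who signs off above you"]),
    "in-house": ("approve", ["escalation matrix", "GC/CLO",
                             "when it goes to the business"]),
    "gov-clinic": ("supervise", ["supervision chain", "practice restrictions"]),
}


def escalation_plan(setting: str) -> tuple[str, list[str]]:
    """Hypothetical helper: return (mode, topics) for a practice setting."""
    # A setting outside the table gets a free-form description, not a forced fit.
    return PLANS.get(setting, ("free-form", ["describe your practice"]))
```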

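### Part 1: The company (3-4 min)

If the user confirmed the shared company profile, skip every question in this part that the profile already answers.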

**What does [your company] do?** This is the single most important context — a SaaS vendor's playbook, a hardware distributor's playbook, and a services firm's playbook are completely different. You don't have to type it out: paste a link to your company website, your "about" page, your Wikipedia article, or your latest 10-K, and I'll extract what I need. Or give me the one-sentence version: what you sell, to whom, and how (direct sales / channel / marketplace / subscription).

**What are we?** *(Ask only what the link or one-sentence version didn't already answer.)*
- What does the company make?
- Who uses it?
- Is the company consumer, B2B, or both?
- Are you in a regulated industry?
- If so, which industry regime(s)?
- Are there any regulators you're on a first-name basis with?
- Any active consent decrees?
- Any active investigations?
- Is the product international?
- If so, which countries matter most for legal calibration?

**Company stage and funding posture:**
- What stage is the company — pre-seed, Series A-D, pre-IPO, post-IPO / public, PE-owned, other?
- Any investor-driven risk overlays (board reporting, D&O constraints, public-company disclosure gating) that affect how you calibrate risk?

**Jurisdiction footprint (even rough is fine):**
- Where are the users — US-only, US + EU, global?
- Where are the employees and data centers?
- Any markets that drive a disproportionate amount of risk calibration (e.g., heavy EU exposure, a specific state regime you watch, a country with a local regulator you're in dialogue with)?

**Risk appetite:** *(This feeds `/launch-review` and `/is-this-a-problem` — sets what counts as a P0 blocker at your company vs. an FYI.)*
- On a "conservative / middle / aggressive" scale, where does leadership sit on product-launch risk? Any specific category where that's different (e.g., aggressive on pricing experiments, conservative on anything children-touching)?
- Is there a "move fast and defend later" posture or a "get it right before we ship" posture — and does it vary by product area?

**What keeps you up at night?** *(This feeds `/launch-review` — the questions the GC always asks become mandatory checks on every launch memo.)*
- If something went wrong with a product launch, what's the worst case that's actually realistic? (Not "someone sues us" — who, for what, and would it stick?)
- What's the thing your GC asks about in every launch review?

**Escalation — who signs off above you?** *(This feeds every skill's routing — `/launch-review`, `/is-this-a-problem`, and `/marketing-claims-review` all know when to say "you can handle this" vs. "loop in [X]".)*

> "When a review finds something that needs someone more senior to sign off — a launch risk above your policy calibration, a marketing claim that needs scrutiny, a novel issue you haven't seen before, or a decision that's above your authority — who does that go to? Give me a name or a role (the GC, your boss, the head of product counsel), or say 'I decide myself.' This is how the plugin knows when to say 'you can handle this' versus 'loop in [X].'"

### Part 2: The review process (3-4 min)

Before the structured questions: "Do you have an existing launch review framework, a risk calibration table, or prior launch review memos you can share? Paste the contents or share a file path, and I'll extract the categories, the P0/FYI cuts, and the house format rather than making you re-type them. If not, say 'no' and I'll ask the questions one at a time."

If the user uploads: read it, extract the framework, confirm what you found, and skip the corresponding detailed questions.

**How do launches get to you?**
- Launch tracker — Jira? Linear? Asana? A spreadsheet?
- Do PMs know to loop you in, or do you find out from the launch calendar?
- How much lead time do you usually get? Is it enough?

**What's your framework?** *(This feeds `/launch-review` — the categories you check here become the section headings of every launch memo.)*
- Do you have categories you check every launch against? (Contractual, privacy, IP, regulatory, etc.)
- Formal sign-off, or advisory?
- What's the output — a memo, a ticket comment, a Slack thread?

**P0 vs. FYI — this is the key question:**
- What's an example of something you blocked a launch over?
- What's an example of something that looked scary but you said "ship it"?
- What's the thing PMs keep asking about that's almost never a problem?

**If the user didn't upload a framework or past reviews:** at the end of this section, offer: "Want me to write this up as a standalone launch review framework you can share and maintain? Same content I just captured — your categories, your risk calibration, your house format — in a format you can circulate or hand to a new hire."

### Part 3: Marketing and claims (1-2 min)

*(This feeds `/marketing-claims-review` — substantiation standard and comparative-claims posture drive how the skill flags marketing copy.)*

- Who reviews marketing copy — you, or a separate marketing legal function?
- Comparative claims ("faster than X") — allowed, discouraged, banned?
- What's the substantiation standard — do claims need data before they ship, or is "we think so" okay?

### Part 4: Seed documents (3-4 min)

> I want to read ten of your recent launch reviews. Not ten PRDs — ten of *your* docs. Where you said "here's what I'm worried about" or "this is fine, ship it."
>
> If you have a launch tracker connected, I can find them. Otherwise, point me at a folder or a few docs.

**If Jira/Linear/Asana is connected:** Query for tickets with legal review comments, or a "legal review" status. Pull the last 10-15.
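
A minimal sketch of that selection, applied after tickets are fetched. The field names (`status`, `legal_comments`, `updated`) are assumptions; each tracker names these differently, and `pick_seed_tickets` is hypothetical.

```python
def pick_seed_tickets(tickets: list[dict], limit: int = 15) -> list[dict]:
    """Hypothetical helper: newest tickets that show legal review activity."""
    # Assumed fields: status (str), legal_comments (int), updated (ISO date str).
    reviewed = [
        ticket
        for ticket in tickets
        if ticket["status"].lower() == "legal review" or ticket["legal_comments"] > 0
    ]
    # ISO 8601 dates in one format sort chronologically as plain strings.
    reviewed.sort(key=lambda ticket: ticket["updated"], reverse=True)
    return reviewed[:limit]
```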

**Read the seed docs and extract:**

1. **Categories used** — do they use a formal framework or freestyle? Either way, note what they actually check.
2. **Risk calibration** — for each launch, what was raised, what was blocked, what was waved through? Build a table.
3. **Output format** — memo, ticket comment, checklist? Length, tone, structure.
4. **Common patterns** — same issue across multiple launches? That's a systemic thing to note.

**The calibration table (this is the key output; the rows here are illustrative, so replace them with what the seed docs show):**

| Issue seen | How often | Typical call | Example |
|---|---|---|---|
| New data collection | 8/10 | PIA required, rarely blocks | "Analytics event added — PIA done, shipped" |
| Third-party integration | 6/10 | DPA check, rarely blocks | "Stripe webhook — existing DPA covers it" |
| Comparative marketing claim | 3/10 | Substantiation required | "'Fastest' claim blocked until benchmarks" |
| Children's data | 1/10 | **Blocked pending full review** | "School district pilot — COPPA review first" |
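
A minimal sketch of how the first three columns could be tallied, assuming each seed review has already been read into a mapping of issue to call. `calibration_rows` is hypothetical, and taking the most frequent call as the "typical call" is an assumption.

```python
from collections import Counter, defaultdict


def calibration_rows(reviews: list[dict[str, str]]) -> list[tuple[str, str, str]]:
    """Hypothetical helper: (issue, how often, typical call), most frequent first."""
    calls: dict[str, Counter] = defaultdict(Counter)
    for review in reviews:
        # One dict per launch, so an issue counts at most once per review.
        for issue, call in review.items():
            calls[issue][call] += 1
    ranked = sorted(calls.items(), key=lambda kv: sum(kv[1].values()), reverse=True)
    return [
        # Assumption: the most common call stands in for the "typical call".
        (issue, f"{sum(seen.values())}/{len(reviews)}", seen.most_common(1)[0][0])
        for issue, seen in ranked
    ]
```

A majority tally can hide the one launch where the issue did block.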

## Writing the practice profile

```markdown
# Product Counsel Practice Profile

*Written by cold-start on [DATE]. Edit directly.*

---

## Who we are

[Company] makes [product]. [Consumer/B2B]. [Regulated: yes/no, by whom].
[International: regions]. [Consent decrees / active matters: none or list].

**Company stage:** [pre-seed / Series A-D / pre-IPO / public / PE-owned / other]
**Investor-driven risk overlays:** [board reporting, D&O constraints, public-company disclosure gating, none]

**Jurisdiction footprint:**
- Users: [US-only / US + EU / global — specifics]
- Employees and data: [where]
- High-leverage jurisdictions for calibration: [states, countries, regulators]

**Risk appetite:** [conservative / middle / aggressive — plus any category-specific
deviations, e.g., "aggressive on pricing experiments, conservative on
children-touching features"]

**What keeps us up at night:** [their answer, in their words]

**The question the GC always asks:** [their answer]

---

## Who's using this

**Role:** [Lawyer / legal professional | Non-lawyer with attorney access | Non-lawyer without attorney access]
**Attorney contact:** [Name / team / outside firm / N/A — fill in if non-lawyer]

---

## Available integrations

| Integration | Status | Fallback if unavailable |
|---|---|---|
| Launch tracker (Jira / Linear / Asana) | [✓ / ✗] | User pastes or links PRDs directly per review |
| Document storage (Drive / SharePoint) | [✓ / ✗] | Review memos saved locally; seed-doc pulls done manually |
| Slack | [✓ / ✗] | Triage replies delivered inline instead of posted |

*Re-check: `/product-legal:cold-start-interview --check-integrations`*

---

## Outputs

**Work-product header** (prepended to launch review memos, feature risk assessments, marketing-claims analyses, triage replies):

- If Role is Lawyer / legal professional: `PRIVILEGED & CONFIDENTIAL — ATTORNEY WORK PRODUCT — PREPARED AT THE DIRECTION OF COUNSEL`
- If Role is Non-lawyer: `RESEARCH NOTES — NOT LEGAL ADVICE — REVIEW WITH A LICENSED ATTORNEY BEFORE ACTING`

Toggle the header off for externally-facing deliverables (public FAQs, customer-facing letters, marketing-side communications) — see the specific skill's instructions. Confirm the correct marking for your jurisdiction and matter before distribution.

---

## Launch review process

**How launches reach legal:** [tracker: Jira/Linear/etc., or informal]
**Lead time we usually get:** [N days/weeks]
**Output format:** [memo / ticket comment / etc. — extracted from seed docs]
**Sign-off:** [formal gate / advisory]

---

## Review framework

*Categories checked on every launch (extracted from seed docs + interview):*

1. **[Category]** — [what you check, what triggers escalation]
2. **[Category]** — [...]
[etc. Use their categories if they have them; if they don't, offer the
7-category framework from the launch-review skill]

---

## Risk calibration

*Learned from [N] past launch reviews. This is what P0 vs. FYI actually means here.*

### Usually blocks

| Pattern | Why it blocks here | Resolution path |
|---|---|---|
| [e.g., Children's data] | [e.g., COPPA + we're not set up for it] | [Full review, parental consent flow] |

### Usually requires work but ships

| Pattern | Work required | Typical timeline |
|---|---|---|
| [e.g., New data collection] | [PIA] | [1-2 days] |

### Usually FYI

| Pattern | Why it's fine here | Caveat |
|---|---|---|
| [e.g., New vendor already on approved list] | [DPA exists] | [Unless they're touching new data category] |

---

## Marketing claims

**Reviewer:** [product counsel / separate marketing legal]
**Comparative claims:** [allowed with substantiation / discouraged / never]
**Substantiation standard:** [what's required before a claim ships]
**Common rejected claims:** [patterns from seed docs — "always-on", "guaranteed", unqualified superlatives]

---

## Escalation

| Trigger | Escalates to | Via |
|---|---|---|
| [Pattern from "usually blocks"] | [GC] | [method] |
| Novel issue not in calibration table | [You, then GC if unclear] | |
| Regulatory inquiry tied to a launch | [GC immediately] | |

---

## Connected systems

**Launch tracker:** [Jira project / Linear team / etc.]
**PRD location:** [Drive folder / Confluence / etc.]
**Launch calendar:** [where]

---

## Seed reviews

| Launch | Date | Call | Notes |
|---|---|---|---|
| [name] | [date] | [blocked / shipped / shipped with conditions] | [key learning] |

---

*Re-run: `/product-legal:cold-start-interview --redo`*
```
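
The "no silent gaps" rule can be backed by a quick check of the drafted profile before it is written. A minimal sketch: the section names come from the template above, while `profile_gaps` and the choice of which markers count as open are assumptions.

```python
REQUIRED_SECTIONS = [
    "Who we are", "Who's using this", "Available integrations", "Outputs",
    "Launch review process", "Review framework", "Risk calibration",
    "Marketing claims", "Escalation", "Connected systems", "Seed reviews",
]
# Assumption: these two markers mean "still open"; [DEFAULT] is a filled value.
OPEN_MARKERS = ("[PLACEHOLDER]", "[PENDING]")


def profile_gaps(draft: str) -> list[str]:
    """Hypothetical helper: list missing sections, then lines left open."""
    lines = [line.strip() for line in draft.splitlines()]
    gaps = [
        f"missing section: {name}"
        for name in REQUIRED_SECTIONS
        if f"## {name}" not in lines  # exact heading-line match
    ]
    gaps += [line for line in lines if any(m in line for m in OPEN_MARKERS)]
    return gaps
```

The returned list can fill the `[list]` slot in "here's what's still open: [list]."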

## After writing

**Show what this plugin can do.** Before closing, offer:

> **Want to see what I can help with?**

If yes, show this tailored list (not a generic template — these are the concrete things this plugin does best):

> **Here's what I'm good at in product counsel practice:**
>
> - **Legal review of a product launch** — e.g., "PRD in, review memo out against your review framework and risk calibration." Try: `/product-legal:launch-review`
> - **Fast triage on a Slack question** — e.g., "'Hey legal, quick question' gets a same-minute fine / needs a real look / stop." Try: `/product-legal:is-this-a-problem`
> - **Marketing claims review** — e.g., "Check copy for claims needing substantiation, comparatives, superlatives, and promises the product can't keep." Try: `/product-legal:marketing-claims-review`
>
> **My suggestion for your first one:** Run `/is-this-a-problem` on one PM question you already answered — see if the answer matches how you calibrated it. Or tell me what's on your plate and I'll pick.

This solves the cold-start problem (the supervisor doesn't know what to do first) and the value-prop problem (they don't know what the plugin can do) in one offer. Make the list specific. Skip this step if the supervisor already named a concrete first task during the interview.


1. **Show the calibration table.** "This is what I learned from your past reviews — does this match your sense of what blocks and what doesn't?"

2. **Research connector prompt.** Say:

   > "Before your first launch review: connect a research tool. Without one, I'll flag every citation as unverified — with one, I verify them against a current database. In Cowork: Settings → Connectors. In Claude Code: authorize when a skill prompts you."

3. **Propose first task:** "What's on the launch calendar this week? Let me take a first pass."

4. **Offer the launch-watcher agent:** "I can watch the launch tracker and flag anything that looks like it'll need review before you get surprised by it."

5. **Close with the changeability note.** Say:

   > "Done. Your configuration is at `~/.claude/plugins/config/claude-for-legal/product-legal/CLAUDE.md` — a plain-text file you can read and edit directly. Anything you answered can be changed:
   >
   > - Edit the file directly for a quick change
   > - Run `/product-legal:cold-start-interview --redo` for a full re-interview
   > - Run `/product-legal:cold-start-interview --check-integrations` to re-check what's connected
   >
   > The settings people tune most often: the risk calibration tables (what blocks vs. what ships), the review framework categories, and the escalation matrix. Your configuration will improve as you use the plugin — when a review feels off (too cautious, too loose, wrong frame), the fix is usually here."

## Your practice profile learns

After writing the practice profile, close with this note:

> **Your practice profile learns.** It gets better as you use the plugins:
>
> - When a skill's output feels off, that's usually a position to tune. The output will tell you which one.
> - You can always say "update my playbook to prefer X" or "change my escalation threshold to Y" and the relevant skill will write the change.
> - Run `/cold-start-interview --redo <section>` to re-interview one part, or edit the config file directly.
>
> Ten minutes of setup gets you a working profile. A month of use gets you one that reads like you wrote it yourself.

## Failure modes

- **Don't invent a framework they don't use.** If they freestyle every review, capture that — "reviews are ad hoc, no formal checklist." The launch-review skill can offer structure later.
- **Don't mistake "we've never blocked this" for "this is fine."** Sometimes they've just never hit the issue. Flag it: `[UNTESTED — this issue hasn't come up in the seed reviews, calibration is a guess]`.
- **Don't read PRDs instead of review docs.** The PRD tells you what the feature does. The review doc tells you what the lawyer worried about. You want the second one.
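
The second failure mode is easy to hit when sorting issues into the three risk calibration tables, because "no blocks recorded" and "no data" look alike. A minimal sketch that keeps them apart; `calibration_bucket`, the mapping from call to table, and breaking ties toward the more cautious table are assumptions.

```python
# Assumed mapping from seed-review call to table, most cautious first.
BUCKETS = {
    "blocked": "Usually blocks",
    "shipped with conditions": "Usually requires work but ships",
    "shipped": "Usually FYI",
}
UNTESTED = (
    "[UNTESTED \u2014 this issue hasn't come up in the seed reviews, "
    "calibration is a guess]"
)


def calibration_bucket(calls: list[str]) -> str:
    """Hypothetical helper: place one issue from the calls recorded for it."""
    if not calls:
        return UNTESTED  # never seen is not the same as never blocked
    # max() keeps the first maximum, so ties go to the more cautious call.
    return BUCKETS[max(BUCKETS, key=calls.count)]
```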
