---
name: customize
description: >
  Guided customization of your product counsel practice profile — change one
  thing without re-running the whole cold-start interview. Adjust risk
  calibration, escalation contacts, launch review framework, marketing
  claims posture, or matter workspace paths. Use when the user says
  "change my [thing]", "update my profile", "edit my framework", "retune
  my calibration", or "customize".
argument-hint: "[section name, or describe what you want to change]"
---

# /customize

## When this runs

The user typed `/product-legal:customize`. They want to change something
in their product counsel profile — a risk calibration threshold, an
escalation contact, a framework section — without re-running the whole
cold-start interview and without hand-editing YAML.

## What to do

1. **Read the config.** Read
   `~/.claude/plugins/config/claude-for-legal/product-legal/CLAUDE.md`
   (and `~/.claude/plugins/config/claude-for-legal/company-profile.md` one
   level up). If the plugin config does not exist or still contains
   `[PLACEHOLDER]` values, say:

   > You haven't run setup yet. Run `/product-legal:cold-start-interview`
   > first — customize is for adjusting a profile you already have.

2. **Show the customizable map.** List what's in the profile, grouped, with a
   one-line summary of the current value:

   - **Company / who you are:** name, industry, jurisdictions, stage,
     practice setting, product surface area *(shared across all 12 plugins;
     changes flow through `company-profile.md`)*
   - **Launch review process:** intake (Jira / Linear / Asana / doc),
     review SLA, launch tiering, PRD location
   - **Review framework:** the categories you review launches against
     (privacy, IP, safety, claims, regulatory, accessibility, security,
     etc.) and how deeply you review each
   - **Risk calibration:** what counts as "P0 blocker", "needs a real look",
     or "fine" at your company, with examples that anchor the labels
   - **Marketing claims:** posture on puffery vs. substantiated claims,
     comparative claims framing, superlatives, house rules for AI-feature
     claims
   - **People:** product partners by surface, escalation chain (your
     manager, GC, risk committee), marketing counterpart
   - **Workflow:** matter workspaces, launch-radar watcher cadence, launch
     review template
   - **Integrations:** status of Jira / Linear / Asana / Slack / document
     storage, plus fallbacks

3. **Ask what they want to change.**

   > What would you like to adjust? Pick a section, or describe the change in
   > your own words.

4. **Make the change.** Show the current value, ask for the new value, explain
   what changes downstream, get the user's confirmation, then write it to the
   config.

   Examples:
   - *Risk calibration tightening "fine" → "needs a real look" for a
     pattern:* "`/is-this-a-problem` and `/launch-review` will start flagging this
     pattern. Existing reviews stay as written; re-run if you want the new
     posture applied."
   - *New launch-review category:* "`/launch-review` will add a section for
     this category. `/is-this-a-problem` will pattern-match it in triage."
   - *Marketing claims posture tightening:* "`/marketing-claims-review` will flag more
     language as needing substantiation or reframing."

5. **For shared-profile changes** (company name, industry, jurisdictions,
   practice setting, stage, product surface area): write to
   `~/.claude/plugins/config/claude-for-legal/company-profile.md` and note:

   > This change affects all 12 plugins — any plugin that reads your
   > jurisdiction footprint now sees [new value].

6. **Close.**

   > Done. Your next output will reflect the change. Anything else? You can
   > run `/product-legal:customize` anytime.
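
The setup check in step 1 and the write routing in steps 4 and 5 amount to
two small decisions. A minimal sketch follows, assuming a plain substring
match is enough to detect an unfinished profile. The paths and the
`[PLACEHOLDER]` marker come from the steps above; the function names and the
field keys are hypothetical, and `product_surface_area` is included because
step 2 lists it in the shared group.

```python
from pathlib import Path

# Paths from steps 1 and 5; "~" is expanded only when a file is read.
CONFIG_ROOT = Path("~/.claude/plugins/config/claude-for-legal")
PLUGIN_CONFIG = CONFIG_ROOT / "product-legal" / "CLAUDE.md"
SHARED_PROFILE = CONFIG_ROOT / "company-profile.md"

# Hypothetical keys for the fields stored in the shared profile.
SHARED_FIELDS = frozenset({
    "company_name",
    "industry",
    "jurisdictions",
    "practice_setting",
    "stage",
    "product_surface_area",
})


def needs_setup(config: Path = PLUGIN_CONFIG) -> bool:
    """Hypothetical helper: True if the cold-start interview must run first."""
    path = config.expanduser()
    if not path.is_file():
        return True  # no plugin config yet
    # Assumption: any remaining marker means setup was never finished.
    return "[PLACEHOLDER]" in path.read_text(encoding="utf-8")


def target_file(field: str) -> Path:
    """Hypothetical helper: pick the file a confirmed change is written to."""
    return SHARED_PROFILE if field in SHARED_FIELDS else PLUGIN_CONFIG
```

When `target_file` returns `SHARED_PROFILE`, the step 5 note about all 12
plugins applies; any other field stays local to this plugin.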

## Guardrails

- **Never delete a section.** If the user wants to "remove" a review
  category, offer to mark it `[Not in scope — route elsewhere]` and name
  the plugin or team that picks it up.
- **Flag internal inconsistency.** If the change would make the profile
  contradict itself (e.g., AI-feature claims scrutiny is on but no AI policy
  commitments are set in `/ai-governance-legal`, or "fast SLA" is paired
  with "every launch requires GC sign-off"), flag the tension.
- **Flag guardrail degradation.** The `[review]` flag, source attribution
  tags, and `[verify]` tags on cited regulations are load-bearing; do not
  remove them. `/marketing-claims-review` exists to enforce the
  substantiation requirement on claims, so weakening that requirement
  defeats the skill.
- **One change at a time.** Don't re-ask the whole interview.
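
Most of these guardrails can be read as checks on a proposed edit before it
is written. A minimal sketch, assuming the profile has already been parsed
into a mapping of section name to text. The function names, the `Owner:`
label, and the settings keys are hypothetical. Source attribution tags are
left out because their format is not spelled out here.

```python
from typing import Any, Dict, List

# Marker and tags named in the guardrails (\u2014 is the dash in the marker).
OUT_OF_SCOPE = "[Not in scope \u2014 route elsewhere]"
PROTECTED_TAGS = ("[review]", "[verify]")


def mark_out_of_scope(sections: Dict[str, str], name: str,
                      owner: str) -> Dict[str, str]:
    """Hypothetical helper: label a section instead of deleting it."""
    updated = dict(sections)  # copy, so the original profile is untouched
    updated[name] = f"{OUT_OF_SCOPE} Owner: {owner}\n{sections[name]}"
    return updated


def check_edit(before: Dict[str, str], after: Dict[str, str]) -> List[str]:
    """Hypothetical helper: list guardrail problems in a proposed edit."""
    problems = [f"section deleted: {name}"
                for name in sorted(before.keys() - after.keys())]
    old_text = "\n".join(before.values())
    new_text = "\n".join(after.values())
    for tag in PROTECTED_TAGS:
        # Fewer occurrences than before means a load-bearing tag was dropped.
        if new_text.count(tag) < old_text.count(tag):
            problems.append(f"tag removed: {tag}")
    return problems


def find_tensions(settings: Dict[str, Any]) -> List[str]:
    """Hypothetical helper covering the two example inconsistencies."""
    tensions = []
    if (settings.get("ai_claims_scrutiny")
            and not settings.get("ai_policy_commitments")):
        tensions.append("AI claims scrutiny without AI policy commitments")
    if settings.get("fast_sla") and settings.get("gc_signoff_every_launch"):
        tensions.append("fast SLA with GC sign-off on every launch")
    return tensions
```

The two checks are kept separate because they lead to different responses:
a deleted section or dropped tag is something to refuse and redirect, while
a tension is something to flag to the user.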
