---
name: feature-risk-assessment
description: >
  Deeper risk assessment for a single feature or product area when the launch
  review found something that needs more than a line item. Structured analysis:
  what could go wrong, how likely, how bad, what mitigates it. Use when the user
  says "deep dive on this risk", "risk assessment for [feature]", "what could
  go wrong with", or when launch-review flags a novel issue.
---

# Feature Risk Assessment

## Matter context

Check `## Matter workspaces` in the practice-level CLAUDE.md. If `Enabled` is `✗` (the default for in-house users), skip the rest of this section: skills use practice-level context and the matter machinery is invisible. If matter workspaces are enabled:

- If there is no active matter, ask: "Which matter is this for? Run `/product-legal:matter-workspace switch <slug>` or say `practice-level`."
- Load the active matter's `matter.md` for matter-specific context and overrides.
- Write outputs to the matter folder at `~/.claude/plugins/config/claude-for-legal/product-legal/matters/<matter-slug>/`.
- Never read another matter's files unless `Cross-matter context` is `on`.
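
A minimal sketch of that branching, to make the order of the checks explicit. The helpers `resolve_context` and `may_read` and the returned dictionary keys are hypothetical, not part of the plugin. It assumes `matter.md` lives in the matter folder and that a `practice-level` answer is treated the same as workspaces being disabled.

```python
from pathlib import Path
from typing import Optional

# Kept unexpanded ("~") because this sketch never touches the filesystem.
MATTERS_ROOT = Path("~/.claude/plugins/config/claude-for-legal/product-legal/matters")

ASK = (
    "Which matter is this for? Run "
    "`/product-legal:matter-workspace switch <slug>` or say `practice-level`."
)


def resolve_context(enabled: bool, active_matter: Optional[str]) -> dict:
    """Hypothetical helper: decide which context to load and where to write."""
    # Assumption: answering "practice-level" behaves like disabled workspaces.
    if not enabled or active_matter == "practice-level":
        return {"action": "practice-level"}
    if active_matter is None:
        return {"action": "ask", "prompt": ASK}
    folder = MATTERS_ROOT / active_matter
    # Assumption: matter.md sits directly inside the matter folder.
    return {"action": "matter", "load": folder / "matter.md", "write_to": folder}


def may_read(target: str, active: str, cross_matter_context: str) -> bool:
    """Hypothetical helper: other matters are readable only if the setting is 'on'."""
    return target == active or cross_matter_context == "on"
```

The `enabled` check comes first so that users with workspaces disabled never see the matter question.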

---

## Purpose

The launch review is broad. This is deep. When a single issue needs more than a table row (a novel AI feature, a children's product, something a regulator is actively looking at), this skill produces a standalone assessment.

Not every launch needs one. Most don't. This is for the roughly 10% where finishing the privacy impact assessment and moving on ("PIA done, shipped") isn't enough scrutiny.

## When to run this

- Launch review found a pattern that's **not in the calibration table** (novel)
- Launch review found something in the **"usually blocks"** category
- GC or leadership asked "what's the risk here" and wants more than a one-liner
- The feature is in an area with **active regulatory attention** (AI, children, biometrics, health)
- Someone outside legal is worried and a structured answer would help

If none of these apply, the launch review is enough. Don't generate paperwork for its own sake.

## Structure

### 1. What we're assessing

One paragraph. What the feature does, what's new about it, why it got escalated to a full assessment.

### 2. The risks

For each distinct risk (aim for 2-5, not 15):

```markdown
### Risk [N]: [Short name]

**Scenario:** [What would have to happen for this to go wrong. Be specific —
not "data breach" but "the recommendation algo surfaces a user's sensitive
category interest to someone who shouldn't see it because X."]

**Who gets hurt:** [Users? The company? A third party? Specific.]

**How likely:** [Low / Medium / High — with a reason. "Low — would require
both X and Y to fail simultaneously." Not just a vibes rating.]

**How bad if it happens:** [Low / Medium / High — with a reason. "High —
regulatory fine + class action exposure + press" vs. "Low — one angry
tweet, no actual harm."]

**Existing mitigations:** [What already reduces the likelihood or impact]

**Gap:** [What's missing, if anything]

**Residual risk:** [After existing mitigations — is this acceptable or does
it need more?]
```

### 3. Regulatory landscape (if relevant)

Only include if a regulator is actively interested in this space. If so:

- Which regulator, and what they've said or done recently
- How this feature would look to them
- Whether we'd rather they hear about it from us or from a headline

### 4. Precedent (if any)

Has another company done something similar? What happened?

- If nothing bad happened → useful, but not dispositive
- If something bad happened → how does their situation differ from ours, and could the same thing happen here?

Don't overweight precedent. Regulators change priorities; one company getting away with something doesn't mean the next one will.

### 5. Options

Present 2-3 realistic paths:

```markdown
| Option | Description | Risk reduction | Cost |
|---|---|---|---|
| A: Ship as designed | [current plan] | None | None |
| B: Ship with [mitigation] | [change] | [how much] | [eng effort, timeline, UX] |
| C: Don't ship [component] | [scope cut] | [how much] | [product impact] |
```

### 6. Recommendation

Pick one. Explain why. Acknowledge what you're trading off.

```markdown
**Recommended: Option [X]**

[Why. What risk remains. Why that's acceptable. Who accepts it.]

**If the answer is "not my call":** [Who decides, what they need to know]
```

## Calibration check

Before finalizing, check against `~/.claude/plugins/config/claude-for-legal/product-legal/CLAUDE.md` → Risk calibration:

- Is this risk assessment calibrated to *this company*, or is it generic?
- A risk that's "High" at a company under a consent decree might be "Medium" at one that isn't
- The assessment should reflect the actual regulatory posture, litigation history, and risk appetite captured in the practice profile

## Handoffs

- **To AI governance:** If an AI feature triggered the deep dive (as is often
  the case), run `/ai-governance-legal:aia-generation [feature]` in parallel or
  immediately after. The feature risk assessment (FRA) frames the decision; the
  AIA documents the AI system itself in the format AI governance needs. They're
  not duplicates: the FRA is a product-legal decision doc; the AIA is the
  governance record.
- **To privacy:** If the feature involves new data collection or processing,
  run `/privacy-legal:pia-generation [feature]`. The FRA's risk section
  will likely overlap with the PIA's. Flag the overlap so work isn't duplicated,
  but both docs need to exist.
- **To AI governance vendor review:** If the feature uses a new AI vendor,
  run `/ai-governance-legal:vendor-ai-review [vendor agreement]` unless it was
  already run during the launch review.
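
The three handoffs are independent, so one feature can trigger all of them. A minimal sketch of the routing: the `handoffs` function and its parameters are hypothetical, and only the slash commands come from the list above.

```python
from typing import List, Optional


def handoffs(
    feature: str,
    ai_triggered: bool,
    new_data_processing: bool,
    new_ai_vendor_agreement: Optional[str] = None,
    vendor_review_done: bool = False,
) -> List[str]:
    """Hypothetical helper: list the follow-up commands a feature needs."""
    commands = []
    # Separate `if` statements (not elif): the handoffs can stack.
    if ai_triggered:
        commands.append(f"/ai-governance-legal:aia-generation {feature}")
    if new_data_processing:
        commands.append(f"/privacy-legal:pia-generation {feature}")
    # Skip the vendor review when the launch review already covered it.
    if new_ai_vendor_agreement and not vendor_review_done:
        commands.append(
            f"/ai-governance-legal:vendor-ai-review {new_ai_vendor_agreement}"
        )
    return commands


# Placeholder arguments: an AI feature with new data and a new, unreviewed vendor.
for command in handoffs("[feature]", True, True, "[vendor agreement]"):
    print(command)
```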

## Output format

Standalone doc, 2-4 pages. Prepend the work-product header from the `## Outputs` section of `~/.claude/plugins/config/claude-for-legal/product-legal/CLAUDE.md` (it differs by user role; see `## Who's using this`).

Not a slide deck, not a memo to file: a decision document that someone reads and then acts on.

Save it in the location that `~/.claude/plugins/config/claude-for-legal/product-legal/CLAUDE.md` → Launch review process specifies for review docs. If the doc will be shared with anyone outside the privileged loop (e.g., posted to a broadly shared ticket), drop the work-product header from that external copy only and keep the privileged original in the matter file.

## Citation check

Any cases, statutes, regulations, or enforcement actions the assessment cites (especially in the Regulatory landscape or Precedent sections) were generated by an AI model and have not been verified against a primary source. Before the decision document goes to a decisionmaker, verify each citation against a legal research tool (Westlaw, CourtListener, or your firm's research platform) for accuracy, good-law status, and current enforcement posture. A risk assessment built on a fabricated enforcement action is worse than no assessment.

> **No silent supplement.** If a research query to the configured legal research tool returns few or no results for the regime or precedent the assessment needs, report what was found and stop. Do NOT fill the gap from web search or model knowledge without asking. Say: "The search returned [N] results from [tool]. Coverage appears thin for [regime / precedent]. Options: (1) broaden the search query, (2) try a different research tool, (3) search the web — results will be tagged `[web search — verify]` and should be checked against the issuing authority before relying, or (4) flag as unverified and stop. Which would you like?" A lawyer decides whether to accept lower-confidence sources.
>
> **Source attribution.** Tag every citation in the Regulatory landscape and Precedent sections with where it came from: `[Westlaw]`, `[CourtListener]`, `[regulator site]`, or the MCP tool name for citations retrieved from a legal research connector; `[web search — verify]` for web-search citations; `[model knowledge — verify]` for citations recalled from training data; `[user provided]` for citations from the feature team. Citations tagged `verify` carry higher fabrication risk and should be checked first. Never strip or collapse the tags — the decisionmaker needs to see which citations to verify first.
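
A minimal sketch of how the tags set the checking order. The `triage` helper, its bucket names, and the placeholder citations are hypothetical, and it assumes each citation is one string that ends with its source tag. It only sorts; it verifies nothing.

```python
import re
from typing import Dict, List

# Assumption: the source tag is the bracketed text at the end of the citation.
TAG = re.compile(r"\[([^\[\]]+)\]\s*$")


def triage(citations: List[str]) -> Dict[str, List[str]]:
    """Hypothetical helper: bucket citations by tag, leaving the tags intact."""
    buckets = {"untagged": [], "check_first": [], "check_next": []}
    for citation in citations:
        match = TAG.search(citation)
        if match is None:
            buckets["untagged"].append(citation)  # breaks the attribution rule
        elif match.group(1).endswith("verify"):
            buckets["check_first"].append(citation)  # higher fabrication risk
        else:
            buckets["check_next"].append(citation)  # still needs verification
    return buckets


# Placeholder strings, not real authorities.
result = triage([
    "Citation A [Westlaw]",
    "Citation B [model knowledge — verify]",
    "Citation C [user provided]",
    "Citation D",
])
```

There is deliberately no "done" bucket: a connector tag records where a citation came from, not that someone has confirmed it.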

## Close with the next-steps decision tree

End with the next-steps decision tree per CLAUDE.md `## Outputs`. Customize the options to what this skill just produced — the five default branches (draft the X, escalate, get more facts, watch and wait, something else) are a starting point, not a lock-in. The tree is the output; the lawyer picks.

## What this skill does not do

- It doesn't assess every feature. Most features get a launch review and that's it.
- It doesn't make the decision. It frames the decision. Someone with authority picks an option.
- It doesn't do quantitative risk modeling; this assessment is qualitative. If the company has a formal risk framework with numbers, use that.
