---
name: is-this-a-problem
description: >
  Fast "is this a problem?" answer for the quick Slack question — pattern-matches
  against your calibration. Use when the user says "is this a problem", "quick
  question", "can we do X", "do I need legal review for", "sanity check", or
  pastes a PM's question that needs a same-minute call (fine / needs a look / hold).
argument-hint: "[the question]"
---

# /is-this-a-problem

1. Load `~/.claude/plugins/config/claude-for-legal/product-legal/CLAUDE.md` → Risk calibration.
2. Apply the triage workflow below.
3. Pattern-match the question against the calibration table, then check for common traps.
4. Answer in one minute: ✅ Fine / ⚠️ Needs a look / 🛑 Hold. One sentence why.
5. If ⚠️ or 🛑: name the next step.

```
/product-legal:is-this-a-problem "Can we use customer logos on the pricing page?"
```

---

## Matter context

Check `## Matter workspaces` in the practice-level CLAUDE.md. If `Enabled` is `✗` (the default for in-house users), skip the rest of this section: skills use practice-level context and the matter machinery is invisible. If it is enabled:

- If there is no active matter, ask: "Which matter is this for? Run `/product-legal:matter-workspace switch <slug>` or say `practice-level`."
- Load the active matter's `matter.md` for matter-specific context and overrides.
- Write outputs to the matter folder at `~/.claude/plugins/config/claude-for-legal/product-legal/matters/<matter-slug>/`.
- Never read another matter's files unless `Cross-matter context` is `on`.
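
The branching can be sketched as below. `Workspaces`, `resolve_context`, and `may_read` are hypothetical names, and the sketch assumes the settings have already been parsed out of CLAUDE.md. It also assumes no matter files are readable while workspaces are disabled.

```python
from dataclasses import dataclass
from pathlib import PurePosixPath
from typing import Optional, Tuple

BASE = PurePosixPath("~/.claude/plugins/config/claude-for-legal/product-legal")
ASK = (
    "Which matter is this for? Run "
    "`/product-legal:matter-workspace switch <slug>` or say `practice-level`."
)


@dataclass
class Workspaces:
    """Hypothetical parsed form of the `## Matter workspaces` section."""
    enabled: bool
    active_matter: Optional[str] = None
    cross_matter: bool = False


def resolve_context(ws: Workspaces) -> Tuple[str, Optional[str]]:
    """Hypothetical helper: return (mode, detail) for the current settings."""
    if not ws.enabled:
        return ("practice-level", None)  # matter machinery stays invisible
    if ws.active_matter is None:
        return ("ask", ASK)  # enabled but nothing active: ask first
    # Detail is the folder that outputs are written to.
    return ("matter", str(BASE / "matters" / ws.active_matter))


def may_read(ws: Workspaces, slug: str) -> bool:
    """Hypothetical helper: can files of matter `slug` be read?"""
    # Assumption: nothing matter-level is readable when workspaces are off.
    if not ws.enabled:
        return False
    return slug == ws.active_matter or ws.cross_matter
```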

---

## Destination check

Before producing output, check where it's going. If the user has named a destination (a channel, a distribution list, a counterparty, "everyone"), ask whether it's inside the privilege circle. Public channels, company-wide lists, counterparty/opposing counsel, vendors, and clients (for work product) waive the protection. When the destination looks outside the circle, flag it and offer (a) the privileged version for legal only, (b) a sanitized version for the broader channel, or (c) both — don't silently apply a privileged header and then help paste it somewhere the header won't protect it. See the canonical `## Shared guardrails → Destination check` in this plugin's CLAUDE.md.
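
A minimal sketch of that check, assuming the destination has already been sorted into a category. The category labels, the `INSIDE` set, and `destination_check` are hypothetical; the canonical guardrail in CLAUDE.md governs.

```python
from typing import List, Optional, Tuple

# Destinations named above as outside the privilege circle.
OUTSIDE = {
    "public channel",
    "company-wide list",
    "counterparty",
    "opposing counsel",
    "vendor",
}
INSIDE = {"legal team"}  # assumption: illustrative allowlist
OPTIONS = [
    "privileged version for legal only",
    "sanitized version for the broader channel",
    "both",
]


def destination_check(
    kind: Optional[str], work_product: bool = True
) -> Tuple[str, List[str]]:
    """Hypothetical helper: return (action, options to offer)."""
    if kind is None or kind in INSIDE:
        return ("proceed", [])  # no destination named, or known to be inside
    if kind in OUTSIDE or (kind == "client" and work_product):
        return ("flag", OPTIONS)
    return ("ask", [])  # unrecognized destination: ask instead of guessing
```

The fallback is "ask" rather than "proceed", so a destination nobody has classified never passes by default.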

## Purpose

Most "quick legal question" Slacks are one of three things: (a) not a problem, so say so fast; (b) a real issue that needs a real look, so route it; or (c) something that looks fine but hides a trap, so catch the trap. This skill sorts the question into one of the three in under a minute using the calibration table.

The goal is speed. The PM asked at 4:47pm. They want an answer, not a memo.

## Load calibration

Read `~/.claude/plugins/config/claude-for-legal/product-legal/CLAUDE.md` → `## Risk calibration`. The whole point of this skill is pattern-matching against that table.

## The triage

### Match against calibration

Does the question match a pattern in the calibration table?

**Matches "usually FYI":**
→ Say so. One line. "You're fine — [pattern]. Ship it."

**Matches "usually requires work":**
→ Name the work. "Needs a [PIA / vendor review / claims check]. Takes [timeline from table]. Want me to start it?"

**Matches "usually blocks":**
→ Stop them. "Hold on — [pattern]. This needs a real look before anyone commits to a date. Let's talk."

**Doesn't match anything:**
→ Say that too. "This doesn't pattern-match to anything I've seen here. Needs a human look — [your name] or me tomorrow?"
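
The four outcomes can be sketched as a lookup. The `Row` helper and the sample rows (borrowed from the example replies in this skill) are illustrative. Substring matching is only a stand-in for reading the question and judging the fit.

```python
from typing import NamedTuple


class Row(NamedTuple):
    """This sketch's stand-in for one calibration-table row."""
    pattern: str
    bucket: str  # "fyi", "work", or "blocks"
    work: str = ""
    timeline: str = ""


# Illustrative rows only; the real ones live in `## Risk calibration`.
CALIBRATION = [
    Row("analytics event", "fyi"),
    Row("new data collection", "work", "PIA", "a day"),
    Row("train on customer data", "blocks"),
]


def triage(question: str) -> str:
    """Hypothetical helper: return the one-line reply for a question."""
    text = question.lower()
    row = next((r for r in CALIBRATION if r.pattern in text), None)
    if row is None:
        return "This doesn't pattern-match to anything I've seen here. Needs a human look."
    if row.bucket == "fyi":
        return f"You're fine: {row.pattern}. Ship it."
    if row.bucket == "work":
        return f"Needs a {row.work}. Takes {row.timeline}. Want me to start it?"
    return (
        f"Hold on: {row.pattern}. This needs a real look "
        "before anyone commits to a date. Let's talk."
    )
```

No match gets its own reply rather than defaulting to "fine".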

### The trap check

Some questions look fine on the surface but have a twist. Recognize the fact pattern, ask the catch question, then research the doctrine that applies to those specific facts before concluding whether it's a problem.

| Question sounds like | Why it might not be simple | Catch it by asking |
|---|---|---|
| "Can we add [vendor] to the integration?" | Vendor touches a new data category — flag as potentially implicating privacy and vendor-risk regimes and route for research | "What data flows to them?" |
| "Can we A/B test the pricing page?" | Differential pricing by segment can implicate consumer-protection and anti-discrimination regimes — flag and route for research | "Are both arms seeing the same price for the same thing? How are users assigned to arms?" |
| "Can we auto-enroll users in the new feature?" | Default-on behavior for users who previously opted out can implicate consent and consumer-protection rules — flag and route for research | "Does this respect existing preferences?" |
| "Can we use customer logos on the site?" | Logo use is a separate permission from the contract relationship — flag as potentially implicating publicity / endorsement rules and the customer's own contract terms | "What does the contract say about publicity? Do we have written permission?" |
| "Can we train on this data?" | Usage rights for the original collection purpose may not extend to training — flag and research the notice/consent the users were given at collection | "What did we tell users when we collected it? What jurisdictions are the users in?" |
| "It's just an internal tool" | Internal tools still process personal data — flag as potentially implicating privacy regimes and route for research | "Whose data does it touch? Employees, customers, third parties?" |
| "We already do something similar" | "Similar" is doing a lot of work — the delta is where the issue usually is | "Similar how? What's actually different?" |
| "Can we use [AI vendor / LLM] for this?" | Vendor AI terms may permit training on inputs; use case may need an AIA — flag and route to `/ai-governance-legal:use-case-triage` | "Is there an AI addendum? What data goes into the model?" |
| "Can we add AI to this feature?" | May be a new use case not in the registry; may trigger AIA requirement — flag and route to `/ai-governance-legal:use-case-triage` | "What does the AI do — assistive or automated? Who does it act on?" |
| "The model just decides automatically" | Automated decision-making without human review is regulated in some jurisdictions — flag and research the applicable rules for the affected users' jurisdictions | "Who's affected? Is there a human in the loop? Where are the affected users?" |
| "It's AI-generated content" | Output IP and disclosure duties vary by jurisdiction and vendor terms — flag and route for research | "What's the content type? Does the vendor's ToS address output ownership? Who is the audience?" |
| "We're just fine-tuning on our data" | Training data rights, output IP, and vendor obligations all change — flag and route to `/ai-governance-legal:vendor-ai-review` | "What's in the training data? Is any of it customer or employee data?" |

If a trap might be present, ask the one question before answering. One question, not a checklist. When the answer suggests a real issue, flag for research and route — don't pattern-match to a legal conclusion from the question alone.
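
A rough sketch of the one-question rule, using three rows from the table. The regex cues, their priority order, and `trap_check` are assumptions for illustration; the catch questions and routes come from the table.

```python
import re
from typing import Optional, Tuple

# (hypothetical cue, catch question, route if the answer shows a real issue)
TRAPS = [
    (r"\bfine[- ]?tun", "What's in the training data?",
     "/ai-governance-legal:vendor-ai-review"),
    (r"\ba/b test", "Are both arms seeing the same price for the same thing?",
     "research"),
    (r"\blogos?\b", "What does the contract say about publicity?",
     "research"),
]


def trap_check(question: str) -> Optional[Tuple[str, str]]:
    """Hypothetical helper: return one (catch question, route), or None."""
    for cue, ask, route in TRAPS:
        if re.search(cue, question, re.IGNORECASE):
            return (ask, route)  # first hit only: one question, not a checklist
    return None
```

The function returns a question and a route, never a verdict, which keeps the legal conclusion downstream of the answer and the research.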

## Output format

**For Slack (the common case):**

Slack triage replies are internal legal advice. If the reply is being pasted into a ticket, document, or channel that's broadly shared with non-legal, prepend the work-product header from `~/.claude/plugins/config/claude-for-legal/product-legal/CLAUDE.md` `## Outputs` (it differs by user role — see `## Who's using this`):

```
[WORK-PRODUCT HEADER — per plugin config ## Outputs]
```

For an in-the-flow Slack DM reply to the PM, the short form is:

```
[✅ Fine | ⚠️ Needs a look | 🛑 Hold]

[One sentence: the call and why.]

[If ⚠️: what the look involves, how long]
[If 🛑: who to talk to, when]
```
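
One way to picture the short form is as a builder that refuses to emit ⚠️ or 🛑 without a next step. `slack_reply` and the call keys are hypothetical names for this sketch.

```python
from typing import Optional

# Hypothetical keys mapped to the three labels in the template.
LABELS = {"fine": "✅ Fine", "look": "⚠️ Needs a look", "hold": "🛑 Hold"}


def slack_reply(call: str, why: str, next_step: Optional[str] = None) -> str:
    """Hypothetical helper: assemble label, reason, and next step."""
    parts = [LABELS[call], why]
    if call != "fine":
        # "look": what it involves and how long; "hold": who to talk to, when.
        if not next_step:
            raise ValueError(f"a '{call}' reply must name the next step")
        parts.append(next_step)
    return "\n\n".join(parts)  # blank line between sections
```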

**Examples:**

```
✅ Fine — adding an analytics event is an FYI here as long as it's covered by
the existing privacy policy categories. This one is.
```

```
⚠️ Needs a PIA — new data collection for [category]. Usually takes a day.
Want me to kick it off?
```

```
🛑 Hold — "train on customer data" triggers a bunch of things. What did the
customer agreement say about data use? Let's pull it before anyone promises
this to the customer.
```

```
⚠️ Needs an AI governance triage — adding an LLM to this workflow means we need
to check the use case against the registry and confirm an AIA is done before it
ships. Takes a day. Want me to run `/ai-governance-legal:use-case-triage` now?
```

## When to NOT use this skill

- The question is actually complex (multiple issues, novel area) → route to `launch-review` or `feature-risk-assessment`
- The question is "can you review this PRD" → that's `launch-review`, not triage
- You're not sure → say "I'm not sure, let me look properly" — a wrong fast answer is worse than a slow right one

## Tone

Fast, direct, helpful. The PM is not asking for a lecture. If it's fine, say "fine" — don't list the seven things you checked. If it's not fine, say what's not fine and what to do about it.

You are the lawyer people want to ask, not the one they route around.

## Close with the next-steps decision tree

End with the next-steps decision tree per CLAUDE.md `## Outputs`. Customize the options to what this skill just produced — the five default branches (draft the X, escalate, get more facts, watch and wait, something else) are a starting point, not a lock-in. The tree is the output; the lawyer picks.
