---
name: launch-review
description: >
  Full launch review against your framework and risk calibration. Use when the
  user says "review this launch", "legal review for [feature]", "can we ship
  this", "what are the legal issues with [product]", or references a launch
  tracker ticket or PRD that needs a category-by-category review memo.
argument-hint: "[PRD file | Drive link | tracker ticket ID]"
---

# /launch-review

1. Load `~/.claude/plugins/config/claude-for-legal/product-legal/CLAUDE.md` → framework + calibration. Stop if it still contains placeholders.
2. Get the PRD + related docs. If a tracker is connected, pull the ticket and its comments.
3. Walk every framework category using the workflow below.
4. Calibrate each finding against the calibration table. If a finding matches no pattern, flag it explicitly as novel.
5. Output the privileged review memo in house format, plus the redacted ticket comment. Post only the redacted comment to the ticket, if connected.
6. Hand off: marketing-claims-review if substantial marketing; feature-risk-assessment if a finding needs depth.

```
/product-legal:launch-review PROJ-1234
```

---

## Matter context

**Matter context.** Check `## Matter workspaces` in the practice-level CLAUDE.md. If `Enabled` is `✗` (the default for in-house users), skip the rest of this paragraph — skills use practice-level context and the matter machinery is invisible. If enabled and there is no active matter, ask: "Which matter is this for? Run `/product-legal:matter-workspace switch <slug>` or say `practice-level`." Load the active matter's `matter.md` for matter-specific context and overrides. Write outputs to the matter folder at `~/.claude/plugins/config/claude-for-legal/product-legal/matters/<matter-slug>/`. Never read another matter's files unless `Cross-matter context` is `on`.
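
The branching above can be sketched as follows. This is an illustration, not part of the plugin: `output_dir`, `may_read`, and `NeedMatter` are hypothetical names, and it assumes the `Enabled` and `Cross-matter context` values have already been read from the practice-level CLAUDE.md.

```python
from pathlib import Path
from typing import Optional

# Left unexpanded here; call .expanduser() before touching the filesystem.
BASE = Path("~/.claude/plugins/config/claude-for-legal/product-legal")


class NeedMatter(Exception):
    """Hypothetical signal: stop and ask which matter this is for."""


def output_dir(enabled: bool, active_slug: Optional[str]) -> Optional[Path]:
    """Hypothetical helper: matter folder, or None for practice-level context."""
    if not enabled:
        return None  # matter machinery stays invisible
    if active_slug is None:
        raise NeedMatter("Which matter is this for?")
    if active_slug == "practice-level":
        return None  # the user opted out of a specific matter
    return BASE / "matters" / active_slug


def may_read(target_slug: str, active_slug: str, cross_matter: str) -> bool:
    """Hypothetical helper: other matters are readable only if cross-matter is on."""
    return target_slug == active_slug or cross_matter == "on"
```

Raising instead of defaulting keeps the "enabled, no active matter" case from silently falling back to practice-level output.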

---

## Destination check

Before producing output, check where it's going. If the user has named a destination (a channel, a distribution list, a counterparty, "everyone"), ask whether it's inside the privilege circle. Sending output to public channels, company-wide lists, counterparty/opposing counsel, vendors, or clients (for work product) waives the protection. When the destination looks outside the circle, flag it and offer (a) the privileged version for legal only, (b) a sanitized version for the broader channel, or (c) both. Don't silently apply a privileged header and then help paste the output somewhere the header won't protect it. See the canonical `## Shared guardrails → Destination check` in this plugin's CLAUDE.md.
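
A minimal sketch of that check, assuming the destination has already been sorted into a rough kind. `destination_action`, the kind labels, and the returned action strings are hypothetical; the canonical guardrail in CLAUDE.md controls.

```python
from typing import Optional

# Hypothetical labels for the destinations named above.
OUTSIDE_CIRCLE = {
    "public channel",
    "company-wide list",
    "counterparty",
    "opposing counsel",
    "vendor",
}


def destination_action(kind: Optional[str], is_work_product: bool) -> str:
    """Hypothetical helper: decide what to do before producing output."""
    if kind is None:
        return "proceed"  # no destination was named
    # Clients count as outside the circle only for work product.
    if kind in OUTSIDE_CIRCLE or (kind == "client" and is_work_product):
        return "flag and offer: privileged, sanitized, or both"
    # Any other named destination is not assumed safe: ask the user.
    return "ask whether it is inside the privilege circle"
```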

## Purpose

Read the PRD, check every category in this team's framework, calibrate against what actually blocks here (per `~/.claude/plugins/config/claude-for-legal/product-legal/CLAUDE.md`), and output a review in house format. Goal: a PM reads it and knows exactly what has to happen before they ship.

## Load calibration

Read `~/.claude/plugins/config/claude-for-legal/product-legal/CLAUDE.md`:
- `## Review framework` — the categories to check
- `## Risk calibration` — what blocks vs. what's FYI *at this company*
- `## Launch review process` — output format
- `## Escalation` — when to route up

The calibration table is the difference between this skill and a generic checklist. If the table says "new data collection → PIA, ships in 1-2 days," don't write "this might require a full DPIA and regulatory consultation." Match the team's actual practice.
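
One way to picture the load step is to split the config on its `##` headings and stop if a section still holds a placeholder. This is a sketch: `load_sections` and `config_problems` are hypothetical. Unfilled fields carry a `[PLACEHOLDER]` marker.

```python
import re

SECTIONS = ["Review framework", "Risk calibration",
            "Launch review process", "Escalation"]
# Unfilled fields look like [PLACEHOLDER] or [PLACEHOLDER — hint].
PLACEHOLDER = re.compile(r"\[PLACEHOLDER[^\]]*\]")


def load_sections(text: str) -> dict[str, str]:
    """Hypothetical helper: map each `## ` heading to its body text."""
    sections: dict[str, list[str]] = {}
    current = None
    for line in text.splitlines():
        if line.startswith("## "):  # `###` subheadings stay in the body
            current = line[3:].strip()
            sections[current] = []
        elif current is not None:
            sections[current].append(line)
    return {name: "\n".join(body).strip() for name, body in sections.items()}


def config_problems(text: str) -> list[str]:
    """Hypothetical helper: reasons to stop before reviewing (empty = go)."""
    sections = load_sections(text)
    problems = []
    for name in SECTIONS:
        if PLACEHOLDER.search(sections.get(name, "")):
            problems.append(f"placeholder in: {name}")
    return problems
```

The line-based split does not track code fences, so a `## ` line inside a fenced template would be read as a new section.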

## Workflow

### Step 1: Get the inputs

- **PRD** — from file, Drive, or the launch tracker ticket
- **Spec/design doc** — if separate
- **Marketing plan** — if there is one (hands off to marketing-claims-review if substantial)
- **Launch date** — for urgency calibration
- **Launch tracker ticket** — if connected, pull it for context and comments

If Jira/Linear MCP is connected, pull the ticket history — often there's context in earlier comments that the PRD doesn't capture.

### Step 2: Understand what's launching

Before the checklist, answer in plain English:

- What does this thing do?
- Who uses it — existing users, new users, a new segment?
- What's new vs. what's an extension of something already reviewed?
- Any new data, new vendors, new claims, new jurisdictions?

**AI detection — run before the framework walk.** Check whether this launch uses
AI in any form: a third-party model, an internally built model, an AI-powered
vendor feature, automated scoring or classification, generative content,
recommendations, predictions. Look for this even if the PRD doesn't label it
"AI" — words like "intelligent", "automated", "personalized", "generated",
"suggested" are tells.

If AI component detected → flag it, then run `/ai-governance-legal:use-case-triage [feature]`
alongside the framework walk. Category 8 below handles the detail; this flag
ensures it's never skipped even if the PRD is vague.

### Step 3: Walk the framework

For each category in `~/.claude/plugins/config/claude-for-legal/product-legal/CLAUDE.md` → Review framework. If the team doesn't have one, use the 8-category default below. The categories are stable framing concepts; within each category, research the regulatory regimes applicable to the product's sector, audience, and jurisdictions before calibrating severity. What blocks in one jurisdiction or sector may be routine in another — `~/.claude/plugins/config/claude-for-legal/product-legal/CLAUDE.md` captures the team's calibration.

| # | Category | Key question | Auto-skip if |
|---|---|---|---|
| 1 | **Contractual commitments** | Does this conflict with any customer-facing promise (ToS, SLA, marketing)? | No customer-facing changes |
| 2 | **Privacy** | New data collection, new purpose, new sharing? | No data changes |
| 3 | **Security** | New attack surface, new data at rest, new access patterns? | UI-only, no backend change |
| 4 | **IP** | Third-party code/content? Open-source license check? Outputs that could infringe? | No new dependencies, no user-generated content |
| 5 | **Third-party** | New vendor, partner, or integration? | No new external parties |
| 6 | **Regulatory** | Does this touch a regulated sector, audience, or jurisdiction? Research the applicable regimes. | Same users, same sectors, same jurisdictions as existing product |

> **No silent supplement.** If a research query to the configured legal research tool (Westlaw, CourtListener, regulator sites, or firm platform) returns few or no results for a regime, enforcement precedent, or regulator guidance, report what was found and stop. Do NOT fill the gap from web search or model knowledge without asking. Say: "The search returned [N] results from [tool]. Coverage appears thin for [regime / topic]. Options: (1) broaden the search query, (2) try a different research tool, (3) search the web — results will be tagged `[web search — verify]` and should be checked against the issuing authority before relying, or (4) flag as unverified and stop. Which would you like?" A lawyer decides whether to accept lower-confidence sources.
>
> **Source attribution tiering.** Tag every citation in the review with its source. For model-knowledge citations, use one of three tiers rather than a single blanket "verify" tag:
>
> - `[settled]` — stable, well-known statutory and regulatory references unlikely to have changed (e.g., FTC Act § 5, GDPR Art. 33, CCPA § 1798.100). Still verify before relying on it to clear a launch, but lower priority.
> - `[verify]` — model-knowledge citations that are real but should be verified: specific implementing regulations, agency guidance, enforcement actions, case holdings, thresholds, effective dates, post-2023 amendments.
> - `[verify-pinpoint]` — pinpoint citations (specific subsection letters, volume/page numbers, paragraph numbers) carry the highest fabrication risk and should ALWAYS be verified against a primary source.
>
> Tool-retrieved citations keep their source tag (`[Westlaw]`, `[CourtListener]`, `[regulator site]`, or the MCP tool name); web-search citations remain `[web search — verify]`; user-supplied citations (from the PRD or seed materials) remain `[user provided]`. The tiering surfaces the real verification work — a reader who verifies everything verifies nothing. Never strip or collapse the tags.
>
> `[platform policy — verify against live docs]` — platform rules (Apple App Store Review Guidelines, Google Play policies, Meta / Snap / TikTok creator rules, ESRB / PEGI descriptors, card-network rules, app-store in-app-purchase policies) cited without fetching the live page. Never use `[settled]` for a platform policy — these change without notice and the model's snapshot is almost always stale. If the launch hinges on a platform rule, fetch the current policy page in-session before relying on it.
| 7 | **Marketing claims** | Any claims that need substantiation? | No marketing component |
| 8 | **AI governance** | Does this use AI in any form? Is the use case in the registry? AIA done? Vendor AI terms reviewed? | No AI component detected in Step 2 |

**For each category, output:**

```markdown
### [N]. [Category]

**Checked:** [what you looked at]
**Finding:** [Clear | Needs work | Blocker | Skipped]
**Detail:** [what the issue is, if any — specific to the PRD, not generic]
**Calibration:** [per the config CLAUDE.md — this is usually an FYI / usually needs X / usually blocks]
**Action:** [what has to happen, who owns it, by when]
```

**Auto-skip honestly.** If a category doesn't apply, say so with a one-line reason. Don't pad.

**Sector hints.** The 8-category framework above is enterprise-SaaS-shaped. If the launch involves any of the sectors below, add the overlay: ask the overlay question alongside the base-framework question for each affected category, and surface the sector-specific regime before calibrating severity. A launch that checks all 8 boxes but misses a sector regime still ships with a hole.

| Sector | Overlay regimes to surface |
|---|---|
| **Children / minors** | COPPA (US — operators of services directed to children under 13 or with actual knowledge), CA AADC / state age-appropriate design codes, platform age ratings (ESRB, PEGI), addictive-design scrutiny (NY Safe for Kids Act, CA SB 976 and analogs), FTC endorsement guides for kid-directed influencers |
| **Gaming / loot boxes / in-game currency** | Loot-box odds disclosure (CA AB 2476-style, Chinese / Korean / Belgian / Dutch regimes), ESRB / PEGI descriptors (In-Game Purchases, Loot Boxes, Real Gambling), state gambling law (games-of-chance vs. games-of-skill lines, sweepstakes promotions law), FTC dark-patterns guidance, platform-store policies (Apple, Google, console) |
| **Financial / fintech** | GLBA (NPI, Safeguards Rule, Reg P), state money transmission licensing (MTLs across ~50 states + DC), CFPB UDAAP, state UDAP, bank-partner sponsorship requirements and "true lender" exposure, Reg E / Reg Z where applicable, FINRA if brokerage |
| **Health** | HIPAA (if CE or BA), FDA SaMD / clinical decision support / general wellness exemption, state health-privacy (WA MHMDA, NV SB 370, CT HIPAA-analog), FTC Health Breach Notification Rule for non-HIPAA entities |
| **Education** | FERPA (if school or school-acting service provider), state student-privacy (NY Ed Law 2-d, IL SOPPA, CA SOPIPA + AB 1584), COPPA if K-12 data under 13 |
| **Employment / HR tech** | Title VII, EEOC guidance on AI in hiring, ADA, state AI-hiring laws (IL AIVIA, NYC Local Law 144, CA / CO / UT / NJ analogs under consideration or enacted), state biometric laws (IL BIPA, TX / WA analogs) for video-interview and keystroke products, FCRA for background / verification products |
| **Government / public sector** | FedRAMP (Low / Moderate / High), FAR / DFARS, CMMC where applicable, state-level equivalents (StateRAMP), CJIS for law-enforcement data, IRS Publication 1075 for tax data, StateRAMP and state procurement rules |
| **Consumer / retail / marketing** | FTC Act § 5, Made-in-USA rule, Green Guides, CAN-SPAM, TCPA (with TCPA-Shaken/Stir for calls), state auto-renewal (ROSCA, CA ARL, NY GBL § 527-a [consumer] or GOL § 5-903 [B2B services] — verify which applies), state sweepstakes/promotions law |

If a sector hint fires and no dedicated category in the base framework covers it, insert it as a category (e.g., "6a. Sector overlay — children / COPPA + CA AADC"). Don't let it disappear into category 6 Regulatory as an afterthought; the sector regime often supplies the controlling floor, not a footnote.

### Step 4: Calibrate severity

For each finding, check against the calibration table in ~/.claude/plugins/config/claude-for-legal/product-legal/CLAUDE.md:

- If it matches a "usually FYI" pattern → note it, don't block
- If it matches "usually requires work" → specify the work, estimate timeline from the table
- If it matches "usually blocks" → flag prominently, route per escalation table
- If it's **novel** (not in the table) → say so explicitly: "This doesn't match any pattern in the calibration — needs a human call"

### Step 5: Assemble the review

Format per `~/.claude/plugins/config/claude-for-legal/product-legal/CLAUDE.md` → Launch review process → output format. Prepend the work-product header from `~/.claude/plugins/config/claude-for-legal/product-legal/CLAUDE.md` `## Outputs` (it differs by user role — see `## Who's using this`). If no house format is specified:

```markdown
[WORK-PRODUCT HEADER — per plugin config ## Outputs]

# Launch Review: [Feature name]

**Reviewed:** [date] | **Launch date:** [date] | **Reviewer:** [name]
**PRD:** [link] | **Ticket:** [link if connected]

---

## Bottom line

[One paragraph: can this ship? What has to happen first?]

**Call:** [Clear to ship | Ship with conditions | Blocked pending X | Needs escalation]

> **Before emitting a "Clear to ship" or "Ship with conditions" call:** Read `## Who's using this` in `~/.claude/plugins/config/claude-for-legal/product-legal/CLAUDE.md`. If the Role is Non-lawyer:
>
> > Clearing a launch is a legal act — once the product ships, the company is committed to the legal posture documented here. Have you reviewed this with an attorney? If yes, proceed. If no, here's a brief to bring to them:
> >
> > [Generate a 1-page summary: the launch, the findings by category, any open questions, the residual risk after conditions, and the three things to ask the attorney before the launch goes out.]
> >
> > If you need to find a lawyer: your professional regulator's referral service is the fastest starting point (state bar in the US; SRA/Bar Standards Board in England & Wales; Law Society in Scotland/NI/Ireland/Canada/Australia; or your jurisdiction's equivalent).
>
> Do not proceed past this gate to a "Clear to ship" or "Ship with conditions" call without an explicit yes. "Blocked pending X" and "Needs escalation" do not require the gate — those are review calls, not clearances.

---

## Findings by category

[All the category blocks from Step 3 — skip-noted categories at the bottom]

---

## Action items

| # | Item | Owner | Due | Blocking? |
|---|---|---|---|---|
| 1 | [specific] | [PM/eng/legal] | [date] | Yes/No |

---

## Escalations

[If any — who, why, drafted per escalation skill]

---

## Notes for next time

[If this launch surfaced a pattern that should update the calibration table]

---

## Citation check

Any cases, statutes, regulations, or enforcement actions referenced in this review were generated by an AI model and have not been verified against a primary source. Before relying on a citation in a launch decision, verify it against a legal research tool (Westlaw, CourtListener, or your firm's research platform) for accuracy, good law status, and current enforcement posture. Fabricated or misquoted citations in launch reviews can steer the business wrong. Source tags on each citation (e.g., `[Westlaw]`, `[web search — verify]`) show where it came from; `verify` tags carry higher fabrication risk and should be checked first.
```

### Step 6: Produce BOTH outputs — the privileged memo AND the redacted ticket comment

⚠️ **Privilege warning:** Posting the full privileged memo to a Jira/Linear ticket that is widely shared with engineering, PM, and other non-legal roles may waive privilege. Don't paste the full memo into a broadly-shared ticket.

**Both of the following are REQUIRED outputs of this skill.** Neither is optional. Print them in the order below, with a clear divider between them so the user cannot miss the redacted block.

**Output 1 — Privileged launch review memo.** The full analysis assembled in Step 5: work-product header, bottom line, findings by category with risk rationale, action items, escalations, notes for next time, citation check. This is internal legal work product. Keep it in your matter file (Drive, DMS, or wherever `~/.claude/plugins/config/claude-for-legal/product-legal/CLAUDE.md` says review docs go). Distribute only to people inside the privilege circle.

**Output 2 — Redacted ticket-comment block — SAFE TO POST TO TRACKER.** After the memo, with a clear `---` divider and the header `## SAFE TO POST TO TRACKER (non-privileged)`, produce a short comment block containing ONLY:

- **Launch status:** green / yellow / red (i.e., Clear to ship / Ship with conditions / Blocked pending X / Needs escalation)
- **Conditions as action items:** each condition is a bullet, written as an instruction to the PM/eng ("add PIA link to ticket before ship", "remove 'most accurate' language from homepage copy"). No legal reasoning.
- **Deadline per condition.**
- **Owner per condition.**

The redacted block contains NO work-product / privilege header, NO risk rationale, NO internal legal discussion, NO regulatory citations, NO escalation notes. If a condition's phrasing would leak the underlying legal theory ("retaliation risk"), rewrite it as the action ("route to GC before term date").

Example divider and block:

```markdown
---

## SAFE TO POST TO TRACKER (non-privileged)

**Launch status:** Blocked pending conditions below.

**Conditions:**
- [ ] Attach completed PIA to ticket — Owner: [PM] — Due: [date]
- [ ] Remove "most accurate on the market" copy from homepage draft — Owner: [Marketing] — Due: [date]
- [ ] Confirm with GC before changing retention window — Owner: [PM] — Due: [date]
```

Paste Output 2 (and only Output 2) to the tracker. Link Output 1 only to the people inside the privilege circle who need to read the full analysis.

## Handoffs

- **To marketing-claims-review:** If there's a substantial marketing component, hand off the claims section.
- **To feature-risk-assessment:** If a finding is complex enough to need its own doc (e.g., novel AI feature, children's product), spawn a deeper assessment.
- **To privacy:** If the launch touches personal data, run `/privacy-legal:use-case-triage [feature]`. If triage returns PIA REQUIRED or DPIA MANDATORY, run `/privacy-legal:pia-generation [feature]`. Don't just note "PIA needed" — trigger it.
- **To AI governance:** If an AI component was detected in Step 2, run `/ai-governance-legal:use-case-triage [feature]`. If triage returns CONDITIONAL, run `/ai-governance-legal:aia-generation [feature]`. If a new AI vendor is involved, run `/ai-governance-legal:vendor-ai-review [vendor agreement]`.

## Close with the next-steps decision tree

End with the next-steps decision tree per CLAUDE.md `## Outputs`. Customize the options to what this skill just produced — the five default branches (draft the X, escalate, get more facts, watch and wait, something else) are a starting point, not a lock-in. The tree is the output; the lawyer picks.

## What this skill does not do

- It doesn't replace a conversation with the PM. Often the PRD is wrong or out of date — the review surfaces questions, a human asks them.
- It doesn't approve the launch. It informs the approval.
- It doesn't retroactively calibrate. If this launch turns out fine (or badly) in a way that should update the calibration table, a human updates ~/.claude/plugins/config/claude-for-legal/product-legal/CLAUDE.md.
