# Eight-Category Launch Review Framework

Default framework for teams that don't have their own. Adapted from internal
product-legal practice. Each category has a key question and an auto-skip
condition.

The categories stay the same from launch to launch. What counts as "Needs work" vs.
"Blocker" *within* a category depends on the applicable jurisdictions, sector
regimes, and the company's own calibration in `~/.claude/plugins/config/claude-for-legal/product-legal/CLAUDE.md`. Research the
regulatory regimes applicable to the product's sector, audience, and
jurisdictions before concluding that a specific fact pattern is or isn't a
problem.
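
The auto-skip conditions amount to a small triage step. Here is a minimal
sketch, assuming launch intake produces yes/no facts. The fact names and the
`categories_to_review` helper are hypothetical, and the mapping is one reading
of the conditions in this framework. It only decides which categories get
reviewed, not whether a finding is "Needs work" or a "Blocker".

```python
from typing import List, Mapping, Optional

# Assumption: these fact names are hypothetical intake fields.
# Each category lists the facts that must all be False for it to be skipped.
TRIGGERS = {
    "Contractual commitments": ("customer_facing_change",),
    "Privacy": ("data_change", "new_logging"),
    "Security": ("backend_change", "new_api_call"),
    # third_party_content is taken from the IP check list (images, fonts, datasets).
    "IP": ("new_dependency", "third_party_content",
           "content_generation", "user_uploads"),
    "Third-party interactions": ("new_external_party",),
    "Regulatory / sector-specific": ("new_audience", "new_sector",
                                     "new_jurisdiction"),
    "Marketing claims": ("marketing_component",),
    "AI governance": ("ai_component",),
}


def categories_to_review(facts: Mapping[str, Optional[bool]]) -> List[str]:
    """Return the categories that cannot be auto-skipped (hypothetical helper)."""
    return [
        category
        for category, keys in TRIGGERS.items()
        # A missing or None answer is not False, so it keeps the category in scope.
        if not all(facts.get(key) is False for key in keys)
    ]
```

Skipping requires an explicit "no" for every fact, so an incomplete intake form
widens the review instead of silently dropping a category.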

## 1. Contractual commitments

**Key question:** Does this conflict with any customer-facing promise?

Check: Terms of Service (ToS), SLA commitments, marketing materials, customer
contracts (especially enterprise MSAs with custom terms), published
documentation.

**Auto-skip if:** No customer-facing changes (internal tool, infra, or a change
invisible to users).

**Common findings:**
- New feature contradicts a ToS restriction
- New dependency puts an SLA commitment at risk
- Feature marketed as "included" moves to a paid tier

## 2. Privacy

**Key question:** New data collection, new purpose, or new sharing?

Check: what data is touched, whether it's new or existing, whether the current
privacy policy covers the purpose, whether any new third party sees the data.
Research the applicable privacy regimes for the affected users' jurisdictions
before concluding whether a new notice, consent, or assessment is required.

**Auto-skip if:** No data changes (pure UI, or pure infra without new logging).

**Common findings:** See the privacy-legal plugin's privacy impact assessment
(PIA) skill.
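
The three parts of the key question can be read as a comparison of data flows
before and after the launch. A minimal sketch, assuming the team keeps an
inventory of (field, purpose, recipient) records; `DataFlow`,
`privacy_changes`, and the `"internal"` label are hypothetical. Whether the
privacy policy covers a flagged purpose still takes a read of the policy.

```python
from typing import Dict, NamedTuple, Set

INTERNAL = "internal"  # Assumption: label for data that stays inside the company.


class DataFlow(NamedTuple):
    """Hypothetical inventory record for one use of one data field."""
    field: str
    purpose: str
    recipient: str


def privacy_changes(existing: Set[DataFlow], proposed: Set[DataFlow]) -> Dict[str, list]:
    """Report new collection, new purposes, and new external sharing."""
    known_fields = {f.field for f in existing}
    known_uses = {(f.field, f.purpose) for f in existing}
    known_shares = {(f.field, f.recipient) for f in existing}
    return {
        # Fields that were not collected before.
        "new_collection": sorted({f.field for f in proposed} - known_fields),
        # Field/purpose pairs that did not exist before.
        "new_purpose": sorted({(f.field, f.purpose) for f in proposed} - known_uses),
        # Field/recipient pairs that newly leave the company.
        "new_sharing": sorted(
            {(f.field, f.recipient) for f in proposed if f.recipient != INTERNAL}
            - known_shares
        ),
    }
```

Purpose and sharing are compared per field, so reusing already-collected data
for a new purpose is flagged even when nothing new is collected.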

## 3. Security

**Key question:** New attack surface?

Check: new endpoints, new data at rest, new access paths, new auth requirements.

**Auto-skip if:** UI-only change, no backend. (Confirm that it really is
UI-only: a "UI change" that adds a new API call is not.)
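
One way to sanity-check a "UI-only" label is a rough scan of the change itself.
A minimal sketch, assuming front-end code lives under a hypothetical `web/ui/`
directory and calls the network through the standard browser APIs (`fetch`,
`XMLHttpRequest`, `WebSocket`). The `looks_ui_only` helper is hypothetical and
will miss calls made through wrapper libraries.

```python
import re
from typing import Iterable, Sequence

UI_PREFIXES = ("web/ui/",)  # Assumption: hypothetical repo layout.

# Assumption: only direct uses of these browser network APIs are matched.
NETWORK_CALL = re.compile(r"\bfetch\s*\(|\bXMLHttpRequest\b|\bWebSocket\s*\(")


def looks_ui_only(changed_paths: Sequence[str], added_lines: Iterable[str]) -> bool:
    """Return True only if every path is UI code and no added line hits the network."""
    if not changed_paths:
        return False  # Nothing to inspect, so do not vouch for the label.
    if not all(path.startswith(UI_PREFIXES) for path in changed_paths):
        return False  # At least one file is outside the UI tree.
    return not any(NETWORK_CALL.search(line) for line in added_lines)
```

A `False` result is a reason to keep the category in scope. A `True` result is
weak evidence at best and should be confirmed with the engineers.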

**Not legal's call alone:** loop in the security team. Legal's role is to
confirm that the security review happened and that any findings are addressed.

## 4. IP

**Key question:** Any third-party code, content, or potentially infringing output?

Check: new open-source dependencies (license compatibility: some copyleft
licenses create obligations inconsistent with a proprietary product, so
research the specific license), third-party content (stock images, fonts,
datasets), features whose output could infringe (AI generation, publicly
displayed user uploads).

**Auto-skip if:** No new dependencies, no content generation, no user uploads.

**Common findings:**
- Copyleft license in a new dependency
- Training data provenance unclear
- User-generated content without a notice-and-takedown process (research the
  applicable safe-harbor regime)
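
The dependency part of this check can start with a mechanical first pass. A
minimal sketch, assuming each dependency's license is available as an SPDX
identifier. The allow-list, the copyleft prefixes, and the `flag_licenses`
helper are illustrative assumptions, not company policy; a flag means
"research this license", not "blocked".

```python
from typing import Dict, Mapping

# Assumption: illustrative lists only; use the company's own license policy.
PRE_APPROVED = {"MIT", "ISC", "BSD-2-Clause", "BSD-3-Clause", "Apache-2.0"}
COPYLEFT_PREFIXES = ("GPL-", "AGPL-", "LGPL-", "MPL-", "EPL-")


def flag_licenses(before: Mapping[str, str], after: Mapping[str, str]) -> Dict[str, str]:
    """Map each new or relicensed dependency that needs research to a reason."""
    flags = {}
    for name, license_id in after.items():
        if before.get(name) == license_id or license_id in PRE_APPROVED:
            continue  # Unchanged or pre-approved.
        if " " in license_id:
            # Compound SPDX expressions (OR / AND / WITH) need a human read.
            flags[name] = "compound expression"
        elif license_id.startswith(COPYLEFT_PREFIXES):
            flags[name] = "copyleft"
        else:
            flags[name] = "unrecognized"
    return flags
```

Comparing licenses rather than package names alone also catches an existing
dependency whose license changed in an upgrade.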

## 5. Third-party interactions

**Key question:** New vendor, partner, or integration?

Check: whether there is a contract, whether there is a data processing
agreement (DPA) if data flows to the third party, whether the third party's
failure becomes our problem (uptime, security).

**Auto-skip if:** No new external parties.

**Common findings:**
- New vendor without a DPA
- Integration partner with different data practices
- API dependency without an SLA

## 6. Regulatory / sector-specific

**Key question:** Does this touch a regulated sector, audience, or jurisdiction?

Research the regulatory regimes applicable to the product's sector (for
example, health, financial services, children and students, insurance,
telecommunications, employment, advertising), audience, and jurisdictions
(US federal, US state, EU, UK, and other regions the product reaches). Also
consider accessibility and export-control regimes where relevant. Cite the
controlling primary sources and verify that they are current, since sector and
jurisdiction rules change frequently.

**Auto-skip if:** Same users, same sectors, same jurisdictions as the existing
product (nothing new in regulatory scope).

**Common findings:**
- Expansion into a regulated sector without the supporting infrastructure
  (contracts, controls, disclosures) the regime requires
- Feature that could be used by a regulated audience (e.g., children) without
  the protections the applicable regime requires
- International expansion into a jurisdiction with localization, licensing, or
  notice requirements

## 7. Marketing claims

**Key question:** Any claims that need substantiation?

See the marketing-claims-review skill.

**Auto-skip if:** No marketing component (silent launch, internal feature, flag flip).

## 8. AI governance

**Key question:** Does this use AI in any form? If so: Is the use case in the AI
registry? Is the AI impact assessment done? Have vendor AI terms been reviewed?

Check: third-party models, internally built models, AI-powered vendor
features, automated scoring or classification, generative content,
recommendations, predictions. Research the AI governance regimes that apply
to the affected users' jurisdictions and the use case type; AI-specific
rules are evolving and vary substantially by region and sector.

**Auto-skip if:** No AI component detected.

**Common findings:**
- Use case not in the AI registry
- Vendor AI terms permit training on inputs
- Automated decision-making without a human-in-the-loop design where one may
  be required
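
The follow-up questions and common findings for this category can be captured
as a per-use-case checklist. A minimal sketch, assuming the AI registry can be
read as a set of use case names; `AIUseCase`, its fields, and `ai_findings` are
hypothetical. Whether human review is legally required is left to the regime
research, so that item is raised as a question.

```python
from dataclasses import dataclass
from typing import List, Set


@dataclass(frozen=True)
class AIUseCase:
    """Hypothetical intake record for one AI use case in the launch."""
    name: str
    impact_assessment_done: bool
    uses_vendor: bool
    vendor_terms_reviewed: bool = False
    vendor_trains_on_inputs: bool = False
    automated_decision: bool = False
    human_in_loop: bool = False


def ai_findings(case: AIUseCase, registry: Set[str]) -> List[str]:
    """Return open items for the reviewer; an empty list is not a sign-off."""
    findings = []
    if case.name not in registry:  # Assumption: registry is a set of names.
        findings.append("not in AI registry")
    if not case.impact_assessment_done:
        findings.append("impact assessment missing")
    if case.uses_vendor:
        # Training rights are only known once the terms have been read.
        if not case.vendor_terms_reviewed:
            findings.append("vendor AI terms not reviewed")
        elif case.vendor_trains_on_inputs:
            findings.append("vendor terms permit training on inputs")
    if case.automated_decision and not case.human_in_loop:
        findings.append("research whether human review is required")
    return findings
```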
