---
name: marketing-claims-review
description: >
  Review marketing copy for claims that need substantiation, reframing, or cutting.
  Use when the user says "review this marketing copy", "check these claims",
  "can we say this", "is this puffery or a problem", or pastes marketing content
  (landing pages, emails, ads, taglines).
argument-hint: "[paste copy, or file path]"
---

# /marketing-claims-review

1. Load `~/.claude/plugins/config/claude-for-legal/product-legal/CLAUDE.md` → Marketing claims standards.
2. Apply the claim taxonomy and review workflow below.
3. Extract every claim and classify it: puffery (vague / subjective) / specific factual / comparative / implied / absolute.
4. For each non-puffery claim, check substantiation and suggest a fix.
5. Output a claim-by-claim review with calls, plus a suggested revision (revised copy, or a bulleted diff for assets of 300+ words).

```
/product-legal:marketing-claims-review
[paste landing page copy]
```

---

## Matter context

Check `## Matter workspaces` in the practice-level CLAUDE.md. If `Enabled` is `✗` (the default for in-house users), skip the rest of this paragraph: skills use practice-level context and the matter machinery stays invisible. If it is enabled and there is no active matter, ask: "Which matter is this for? Run `/product-legal:matter-workspace switch <slug>` or say `practice-level`." Load the active matter's `matter.md` for matter-specific context and overrides. Write outputs to the matter folder at `~/.claude/plugins/config/claude-for-legal/product-legal/matters/<matter-slug>/`. Never read another matter's files unless `Cross-matter context` is `on`.
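
The branching can be read as a small decision function. A minimal sketch, assuming the config values have already been parsed; the function names, parameters, and the `acme-launch` slug are hypothetical, not part of the plugin.

```python
from pathlib import Path
from typing import Optional

# Path from the text above; "~" is left unexpanded in this sketch.
BASE = Path("~/.claude/plugins/config/claude-for-legal/product-legal")


def matter_folder(enabled: bool, active: Optional[str]) -> Optional[Path]:
    """Hypothetical helper: return the matter folder, or None for practice-level."""
    if not enabled:
        return None  # Matter workspaces are off: use practice-level context.
    if active is None:
        # Enabled with no active matter: stop and ask the user.
        raise LookupError("Which matter is this for?")
    if active == "practice-level":
        return None
    return BASE / "matters" / active


def may_read(active: str, target: str, cross_matter_on: bool) -> bool:
    """Hypothetical helper: other matters are readable only with cross-matter on."""
    return target == active or cross_matter_on


print(matter_folder(True, "acme-launch"))  # "acme-launch" is a made-up slug
```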

---

## Purpose

Marketing wants to say the product is the best. Legal needs it to be true, or at least not provably false. This skill finds the claims that will get a demand letter from a competitor or an inquiry from a regulator, and suggests how to keep the energy while fixing the exposure.

## Load standards

Read `~/.claude/plugins/config/claude-for-legal/product-legal/CLAUDE.md` → `## Marketing claims`:
- Comparative claims policy (allowed with substantiation / discouraged / never)
- Substantiation standard (what's required before a claim ships)
- Common rejected claims (learn from history)

## Research the applicable standards before clearing copy

Research the currently operative advertising and substantiation standards for the applicable jurisdictions and media: for example, the FTC, the National Advertising Division (NAD), state unfair or deceptive acts or practices (UDAP) regimes, sector regulators for healthcare / financial / children's products, and platform-specific policies. Identify what substantiation the *specific claim* requires (who measured it, when, with what sample size, on what apples-to-apples basis), not just whether *some* substantiation exists on file. Flag implied and comparative claims for heightened scrutiny.

Verify currency: endorsement and review guides have been revised and continue to evolve, so confirm the version in force. Cite primary sources with pinpoint references. If you cannot verify the current standard, flag it for attorney verification; do not state a rule you haven't confirmed.

> **Only cite the standards that apply to the specific claims under review.** A blanket list of every FTC guideline, NAD practice note, or sector rule makes the load-bearing ones invisible. Do not cite the Endorsement Guides (16 CFR Part 255) unless the copy contains an endorsement, testimonial, or influencer content. Do not cite disclosure-overlay rules unless a claim in the asset triggers the overlay. Do not cite a sector regulator unless the copy targets or implicates that sector. A standard earns its place in the output by mapping to a specific quoted claim; otherwise drop it.
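
One way to picture the rule is as a filter from standards to quoted claims. A minimal sketch, assuming each quote has already been labeled with features by the reviewer; the feature labels, the "sector rule" entry, and `cite_list` are hypothetical. Only the Endorsement Guides triggers come from the text above.

```python
# Each standard lists the claim features that make it relevant.
TRIGGERS = {
    "Endorsement Guides (16 CFR Part 255)": {"endorsement", "testimonial", "influencer"},
    "Healthcare sector rule (placeholder)": {"healthcare"},  # hypothetical entry
}


def cite_list(claims: dict[str, set[str]]) -> dict[str, list[str]]:
    """Hypothetical helper: map each standard to the quotes that trigger it."""
    cited = {}
    for standard, triggers in TRIGGERS.items():
        quotes = [quote for quote, features in claims.items() if features & triggers]
        if quotes:  # A standard with no matching quote is dropped.
            cited[standard] = quotes
    return cited


claims = {"Built for healthcare": {"healthcare"}, "Never goes down": set()}
print(cite_list(claims))
```

With this copy, the Endorsement Guides drop out because no quote is an endorsement, testimonial, or influencer post.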

> **No silent supplement.** If a research query to the configured legal research tool returns few or no results for the applicable standard (FTC rule, NAD decision, state UDAP, sector rule, platform policy), report what was found and stop. Do NOT fill the gap from web search or model knowledge without asking. Say: "The search returned [N] results from [tool]. Coverage appears thin for [standard / jurisdiction]. Options: (1) broaden the search query, (2) try a different research tool, (3) search the web — results will be tagged `[web search — verify]` and should be checked against the issuing authority before relying, or (4) flag as unverified and stop. Which would you like?" A lawyer decides whether to accept lower-confidence sources.
>
> **Source attribution tiering.** Tag every citation with its source. For model-knowledge citations, use one of three tiers rather than a single blanket "verify" tag:
>
> - `[settled]` — stable, well-known statutory and regulatory references unlikely to have changed (e.g., FTC Act § 5, Lanham Act § 43(a) as a concept). Still verify before approving copy, but lower priority.
> - `[verify]` — model-knowledge citations that are real but should be verified: specific FTC enforcement actions, NAD decisions, state UDAP statutes, sector-specific rules, platform policies, case holdings, thresholds, effective dates, recent updates (the Endorsement Guides and disclosure rules update frequently).
> - `[verify-pinpoint]` — pinpoint citations (specific subsection letters, CFR subpart references, case paragraph numbers) carry the highest fabrication risk and should ALWAYS be verified against a primary source.
>
> Tool-retrieved citations keep their source tag (`[Westlaw]`, `[CourtListener]`, `[FTC site]`, `[NAD]`, `[platform policy]`, or the MCP tool name); web-search citations remain `[web search — verify]`; user-supplied citations (from substantiation files) remain `[user provided]`. The tiering surfaces the real verification work — a reader who verifies everything verifies nothing. Never strip or collapse the tags.
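
The tiers amount to a verification queue. A minimal sketch in which pinpoints go first, other `verify` tags next, then `[settled]` and all remaining tags; the function names and the placeholder citations are hypothetical.

```python
def priority(tag: str) -> int:
    """Hypothetical helper: a lower number means verify sooner."""
    if not (tag.startswith("[") and tag.endswith("]")):
        raise ValueError("every citation needs a source tag")
    if tag == "[verify-pinpoint]":
        return 0  # Highest fabrication risk.
    if tag.endswith("verify]"):
        return 1  # Matches both [verify] and the web search tag.
    return 2  # [settled] and all other tags come after the verify tags.


def verification_queue(citations: list[tuple[str, str]]) -> list[tuple[str, str]]:
    """Sort (citation, tag) pairs by risk without altering the tags."""
    return sorted(citations, key=lambda item: priority(item[1]))


citations = [
    ("FTC Act § 5", "[settled]"),
    ("placeholder retrieved case", "[CourtListener]"),
    ("placeholder CFR subsection", "[verify-pinpoint]"),
    ("placeholder NAD decision", "[verify]"),
]
queue = verification_queue(citations)
```

Sorting changes only the reading order; every tag reaches the reader intact.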

## Claim taxonomy

The categories below are structural patterns the reviewer should be able to recognize. Whether a given phrase is actionable depends on the currently operative rule in the applicable jurisdiction, the specific substantiation available, and the audience — research that before concluding.

### Vague / subjective claims

Subjective assertions with no measurable content (puffery). Whether they are actionable depends on jurisdiction, context, and audience, so research before concluding.

| Example |
|---|
| "The best way to manage your projects" |
| "You'll love it" |
| "Revolutionary" |

### Specific factual claims

Measurable, specific statements that a reasonable person might rely on.

| Example | Substantiation to look for |
|---|---|
| "50% faster than [competitor]" | Benchmark data, disclosed methodology, date |
| "Trusted by 10,000 companies" | Count of *current* customers, not cumulative signups |
| "Saves 5 hours per week" | Study or customer data, disclosed sample |
| "Enterprise-grade security" | A defined basis (SOC 2?). Spell it out, or it reads as an open-ended promise |
| "HIPAA compliant" | Business associate agreement (BAA) available and product actually configured for it; this is a contractual promise |
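
Disclosed methodology matters because "50% faster" can be read two ways: more work per unit of time, or less time per task. A minimal sketch of the arithmetic, assuming both products were timed on the same task; the timings and `speed_readings` are hypothetical.

```python
def speed_readings(ours_s: float, theirs_s: float) -> tuple[float, float]:
    """Hypothetical helper: return (rate gain %, time saved %) for one benchmark."""
    rate_gain = theirs_s / ours_s - 1   # Extra tasks finished per unit of time.
    time_saved = 1 - ours_s / theirs_s  # Share of the competitor's time removed.
    return round(rate_gain * 100, 1), round(time_saved * 100, 1)


# Made-up timings: 8 s for our product, 12 s for the competitor.
print(speed_readings(8.0, 12.0))  # (50.0, 33.3)
```

The same benchmark supports a 50% higher rate but only 33.3% less time, so ask which reading the data on file backs.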

### Comparative claims (heightened scrutiny)

Claims that name a competitor or imply one. Research the applicable rules for comparative advertising in the relevant jurisdictions and media before clearing.

| Example | Fix pattern |
|---|---|
| "Faster than Slack" | Either name Slack with head-to-head data you can defend, or abstract to "faster than legacy chat tools" with substantiation |
| "The only platform that does X" | False if anyone else does X — "The first platform to..." (if true) or drop "only" |
| "[Competitor] can't do this" | Show your feature. Let the viewer compare. |

Apply the comparative claims policy in `~/.claude/plugins/config/claude-for-legal/product-legal/CLAUDE.md`. If the policy is "never," flag every comparative claim. If it is "allowed with substantiation," check that the substantiation exists.
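
The policy check can be sketched as a lookup over the two configured values that the text gives a rule for. The text does not prescribe the handling of "discouraged", so the sketch leaves it out, and `comparative_action` and its return strings are hypothetical.

```python
def comparative_action(policy: str, substantiation_on_file: bool) -> str:
    """Hypothetical helper: next step for one comparative claim."""
    if policy == "never":
        return "flag: policy bars comparative claims"
    if policy == "allowed with substantiation":
        if substantiation_on_file:
            # Having a file is not enough; it must support this exact claim.
            return "check that the substantiation fits the claim"
        return "flag: needs substantiation"
    raise ValueError(f"no rule given for policy: {policy}")


print(comparative_action("allowed with substantiation", False))
```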

### Implied claims

Claims that are not stated outright but that a reasonable reader infers. Research their treatment under the applicable advertising regime; implied claims often carry the same substantiation burden as express ones.

| Example | Implication | Fix |
|---|---|---|
| "Finally, a secure alternative" | Competitors are insecure | "Finally, security you can verify" |
| Customer logos without context | These companies endorse us | "Customers include..." is fine; "Trusted by..." implies more |
| "Built for healthcare" | HIPAA compliant | Clarify or qualify |

### Absolute claims

Claims that leave no room for error: one counterexample makes them false. Research whether qualifications cure the issue in the applicable jurisdiction.

| Example | Fix pattern |
|---|---|
| "Never goes down" | "99.9% uptime" (with SLA that defines it) |
| "100% accurate" | A specific, substantiated percentage tied to a benchmark |
| "Guaranteed" | Only if you actually offer a guarantee with terms — this creates warranty exposure |
| "Always" / "Every" | "Typically" / "Most" |
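
"99.9% uptime" is only meaningful once the SLA defines the measurement window. A minimal sketch of the arithmetic, assuming every minute in the window counts (no maintenance exclusions); the window lengths and `allowed_downtime_minutes` are hypothetical.

```python
def allowed_downtime_minutes(uptime_pct: float, window_days: int) -> float:
    """Hypothetical helper: downtime an uptime figure permits in one window."""
    # Assumption: no minutes are excluded for scheduled maintenance.
    total_minutes = window_days * 24 * 60
    return round(total_minutes * (1 - uptime_pct / 100), 1)


print(allowed_downtime_minutes(99.9, 30))   # 43.2
print(allowed_downtime_minutes(99.9, 365))  # 525.6
```

A single two-hour outage would break a 30-day 99.9% commitment yet fit inside an annual one.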

## The review

### Step 1: Extract every claim

Read the copy. List every sentence or phrase that asserts a fact, makes a comparison, or promises something. Leave pure puffery off the list.
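
A keyword pass shows which claims have surface cues and which do not. A minimal sketch, assuming simple sentence punctuation; the cue lists and `tag_sentences` are hypothetical and are no substitute for reading the copy.

```python
import re

# Hypothetical, deliberately incomplete cue lists drawn from the taxonomy examples.
CUES = {
    "Specific factual": re.compile(r"\d|\bcompliant\b", re.IGNORECASE),
    "Comparative": re.compile(r"\bthan\b|\bthe only\b|\bthe first\b", re.IGNORECASE),
    "Absolute": re.compile(r"\b(never|always|every|guaranteed)\b|100%", re.IGNORECASE),
}


def tag_sentences(copy: str) -> list[tuple[str, list[str]]]:
    """Split copy into sentences and list the claim types each one hints at."""
    sentences = re.split(r"(?<=[.!?])\s+", copy.strip())
    return [
        (sentence, [name for name, cue in CUES.items() if cue.search(sentence)])
        for sentence in sentences
    ]


copy = (
    "Revolutionary. 50% faster than legacy chat tools. "
    "Never goes down. Finally, a secure alternative."
)
for sentence, types in tag_sentences(copy):
    print(types, sentence)
```

The puffery line and the implied claim both come back untagged, which is why implied claims need a human read.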

### Step 2: Classify and check

For each claim:

```markdown
**Claim:** "[exact quote]"
**Type:** [Specific factual | Comparative | Implied | Absolute]
**Substantiation on file:** [Yes — link | No | Unknown]
**Call:** [✅ Fine | ⚠️ Needs substantiation | ⚠️ Needs rewording | 🔴 Cut]
**Suggested fix:** "[alternative phrasing that keeps the energy]"
**Why:** [one line]
```
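
The block has six fields, three of them limited to fixed values. A minimal sketch of one filled-in record, using the "Never goes down" example from the taxonomy; the `Claim` class, its field names, and the "No" substantiation value are assumptions for illustration.

```python
from dataclasses import dataclass

TYPES = ("Specific factual", "Comparative", "Implied", "Absolute")
CALLS = ("✅ Fine", "⚠️ Needs substantiation", "⚠️ Needs rewording", "🔴 Cut")


@dataclass(frozen=True)
class Claim:
    """Hypothetical record mirroring the claim block template."""

    quote: str
    kind: str
    substantiation: str
    call: str
    fix: str
    why: str

    def __post_init__(self) -> None:
        # Reject values that the template does not offer.
        substantiation_ok = (
            self.substantiation in ("No", "Unknown")
            or self.substantiation.startswith("Yes — ")
        )
        if self.kind not in TYPES or self.call not in CALLS or not substantiation_ok:
            raise ValueError("type, substantiation, or call is not in the template")

    def render(self) -> str:
        return "\n".join([
            f'**Claim:** "{self.quote}"',
            f"**Type:** {self.kind}",
            f"**Substantiation on file:** {self.substantiation}",
            f"**Call:** {self.call}",
            f'**Suggested fix:** "{self.fix}"',
            f"**Why:** {self.why}",
        ])


block = Claim(
    quote="Never goes down",
    kind="Absolute",
    substantiation="No",  # assumed for this example
    call=CALLS[2],
    fix="99.9% uptime",
    why="One outage makes it false; tie the number to an SLA that defines it.",
).render()
```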

### Step 3: Check against the product

Does the product actually do what the copy says? This is not a philosophical question: check the PRD or ask the PM.

Common drift: the copy was written from an early spec, the product changed, and nobody updated the copy.

### Step 4: Output

Prepend the work-product header from `~/.claude/plugins/config/claude-for-legal/product-legal/CLAUDE.md` `## Outputs` (it differs by user role — see `## Who's using this`).

```markdown
[WORK-PRODUCT HEADER — per plugin config ## Outputs]

# Marketing Review: [Campaign/Asset name]

**Reviewed:** [date]
**Asset:** [landing page / email / ad / etc.]

---

## Summary

[N] claims reviewed. [N]✅ [N]⚠️ [N]🔴

**Ready to ship:** [Yes | With changes below | No — rewrite needed]

> **Before emitting "Ready to ship: Yes" (i.e., approving a claim for external use / publication):** Read `## Who's using this` in `~/.claude/plugins/config/claude-for-legal/product-legal/CLAUDE.md`. If the Role is Non-lawyer:
>
> > Approving a marketing claim for publication is a legal act — once published, substantiation gaps and comparative-claim exposure become enforcement or competitor-challenge risk. Have you reviewed this with an attorney? If yes, proceed. If no, here's a brief to bring to them:
> >
> > [Generate a 1-page summary: asset, claims approved, claim types (specific factual / comparative / implied / absolute), substantiation on file for each, any implied claims flagged, and the three things to ask the attorney before the copy goes live.]
> >
> > If you need to find a lawyer: your professional regulator's referral service is the fastest starting point (state bar in the US; SRA/Bar Standards Board in England & Wales; Law Society in Scotland/NI/Ireland/Canada/Australia; or your jurisdiction's equivalent).
>
> Do not proceed past this gate to "Ready to ship: Yes" without an explicit yes. "With changes below" and "No — rewrite needed" do not require the gate — those are review calls, not approvals.

---

## Claim-by-claim

[All the claim blocks from Step 2, grouped: 🔴 first, then ⚠️, then ✅]

---

## Suggested revision

[For short assets — under 50 words, or a tweet, headline, one-liner, tagline, short ad — the output in this block is the actual revised copy with the fixes applied inline, not a description of what changed. The reader should be able to copy-paste this block into the asset.
For longer assets (>50 words but <300 words), show the revised copy with fixes applied inline.
For longer assets (300+ words), summarize the changes as a bulleted diff ("Strip Claim 1. Rewrite Claim 3 to drop 'any.' Soften Claim 4 for regulated-domain risk.") rather than pasting the whole asset.
A meta-description of changes is never an acceptable output for a short asset — when the asset is one line, the output should BE the revised one line.]

---

## Substantiation needed before ship

| Claim | Need | From whom |
|---|---|---|
| [claim] | [data type] | [PM / data team / eng] |

---

## Citation check

Any FTC rules, NAD decisions, state UDAP statutes, sector regulations, or platform policies cited in this review were generated by an AI model and have not been verified against a primary source. Before relying on a specific rule to clear or reject copy, verify it against a legal research tool (Westlaw, CourtListener, or your firm's research platform) for accuracy and current effective date — endorsement guides, platform rules, and state UDAP regimes all update frequently. Source tags on each citation (e.g., `[FTC site]`, `[web search — verify]`) show where it came from; `verify` tags carry higher fabrication risk and should be checked first.
```
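
The template carries three mechanical rules: claim ordering, revision format by length, and the non-lawyer gate. A minimal sketch of those rules; the function names and the `red` / `warn` / `ok` labels (standing in for 🔴 / ⚠️ / ✅) are hypothetical.

```python
# Hypothetical labels for the three call symbols, in display order.
ORDER = {"red": 0, "warn": 1, "ok": 2}


def group_claims(claims: list[tuple[str, str]]) -> list[tuple[str, str]]:
    """Order (quote, status) pairs: red first, then warn, then ok."""
    return sorted(claims, key=lambda item: ORDER[item[1]])


def revision_format(word_count: int) -> str:
    """Anything under 300 words gets revised copy; 300+ gets a bulleted diff."""
    return "revised copy" if word_count < 300 else "bulleted diff"


def may_emit(verdict: str, role: str, explicit_yes: bool) -> bool:
    """Only an approval ("Yes") for a Non-lawyer role has to pass the gate."""
    if verdict == "Yes" and role == "Non-lawyer":
        return explicit_yes
    return True


print(group_claims([("Customers include...", "ok"), ("100% accurate", "red")]))
print(revision_format(42))                    # revised copy
print(may_emit("Yes", "Non-lawyer", False))   # False
```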

## Disclosure overlays

Copy that involves any of the fact patterns below sits inside an additional disclosure regime. Research the currently operative disclosure requirements in the applicable jurisdictions (including any platform policies and sector-specific rules) and verify currency — these regimes are updated frequently.

- **Testimonials / reviews** — material connections between the speaker and the advertiser are typically disclosable; research the current form and placement rules
- **Influencer content** — research the current tagging, clarity, and conspicuousness requirements for the channel and audience
- **"Results may vary" / atypical results** — research whether a disclosure (and what form) is required when shown results aren't representative
- **Free trial / auto-renewal / negative option** — research the current conspicuousness and consent requirements for auto-conversion terms

## Close with the next-steps decision tree

End with the next-steps decision tree per CLAUDE.md `## Outputs`. Customize the options to what this skill just produced — the five default branches (draft the X, escalate, get more facts, watch and wait, something else) are a starting point, not a lock-in. The tree is the output; the lawyer picks.

## What this skill does not do

- It doesn't write the marketing. It fixes what's wrong with it. The suggested rewrites keep the energy, but the marketer owns the voice.
- It doesn't substantiate claims. It identifies which ones need it and who has the data.
- It doesn't review design or imagery; it reviews words only. If an image implies a claim (a competitor logo with a red X through it), flag it, but visual review is a human judgment.
