---
name: matter-workspace
description: >
  Manage matter workspaces: create, list, switch, close, or detach (practice-level).
  Use when working across multiple clients or matters in private practice, so
  context from one engagement doesn't leak into another.
argument-hint: "<new | list | switch | close | none> [slug]"
---

# /matter-workspace

Practitioners work across multiple clients and matters. A matter workspace keeps one client or engagement's context separate from every other. This skill manages those workspaces.

## Subcommands

- `/product-legal:matter-workspace new <slug>` — create a new matter workspace, run a short intake, write `matter.md`
- `/product-legal:matter-workspace list` — list matters with status and active flag
- `/product-legal:matter-workspace switch <slug>` — set the active matter
- `/product-legal:matter-workspace close <slug>` — archive a matter (move to `~/.claude/plugins/config/claude-for-legal/product-legal/matters/_archived/`, never delete)
- `/product-legal:matter-workspace none` — detach from any active matter, work at practice-level only

## Instructions

1. Read `~/.claude/plugins/config/claude-for-legal/product-legal/CLAUDE.md` and confirm the `## Matter workspaces` section is populated. If `Enabled` is `✗`, tell the user: "Matter workspaces are off. You're configured as an in-house practice with one client, so the plugin works from practice-level context automatically. If you actually work across multiple clients, re-run `/product-legal:cold-start-interview --redo` and select a private-practice setting. Otherwise, you don't need `/matter-workspace` at all." Then stop. Don't treat this as an error; the disabled state is the expected one for in-house users.
2. Apply the storage layout and subcommand logic below.
3. Dispatch on the first token of `$ARGUMENTS`:
   - `new` → run the intake interview, write `~/.claude/plugins/config/claude-for-legal/product-legal/matters/<slug>/matter.md`, seed `history.md` and `notes.md`.
   - `list` → enumerate `~/.claude/plugins/config/claude-for-legal/product-legal/matters/*/matter.md`, print a table, mark the active matter.
   - `switch` → update the `Active matter:` line in the practice-level CLAUDE.md.
   - `close` → log the close date in the matter's `history.md`, then move `~/.claude/plugins/config/claude-for-legal/product-legal/matters/<slug>/` to `~/.claude/plugins/config/claude-for-legal/product-legal/matters/_archived/<slug>/`.
   - `none` → set `Active matter:` to `none — practice-level context only`.
4. Before writing anything, show the user what will change and get confirmation.
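
The dispatch step can be sketched as follows. This is a minimal sketch; the function name is hypothetical.

```python
from typing import Optional, Tuple

SUBCOMMANDS = {"new", "list", "switch", "close", "none"}
NEEDS_SLUG = {"new", "switch", "close"}


def parse_arguments(arguments: str) -> Tuple[str, Optional[str]]:
    """Hypothetical helper: split $ARGUMENTS into (subcommand, slug)."""
    tokens = arguments.split()
    if not tokens or tokens[0] not in SUBCOMMANDS:
        raise ValueError("expected one of: new, list, switch, close, none")
    command = tokens[0]
    slug = tokens[1] if len(tokens) > 1 else None
    if command in NEEDS_SLUG and slug is None:
        raise ValueError(f"{command} needs a slug")
    return command, slug
```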

## Notes

- This skill never reads across matters unless `Cross-matter context` is `on` in the practice-level CLAUDE.md.
- Archiving is not deletion — closed matters remain readable for retention/conflicts purposes.
- Slugs are lowercase with hyphens. If a slug is reused across archived and active, the archived one is preserved under `_archived/<slug>/`.

---

# Matter Workspace

Multi-client practitioners (private practice: solo, small firm, large firm) work across many matters. Context from one matter must not leak into another. This skill is the thin file-management layer that keeps them separate.

**Default state is off.** In-house users never see matter workspaces; they run at practice level only. Matter workspaces turn on at cold-start for private-practice users, or by editing `## Matter workspaces` in the practice-level CLAUDE.md. If `Enabled` is `✗`, no subcommand runs; the `/matter-workspace` command explains the disabled state and suggests `/product-legal:cold-start-interview --redo` for users who actually need matter isolation.

## Storage layout

All matter data lives under:

```
~/.claude/plugins/config/claude-for-legal/product-legal/
├── CLAUDE.md                       # practice-level profile
└── matters/
    ├── <slug>/
    │   ├── matter.md               # client, counterparty, matter type, key facts, overrides
    │   ├── history.md              # dated log of events, decisions, drafts, reviews
    │   ├── notes.md                # free-form working notes
    │   └── outputs/                # skill outputs for this matter (optional subfolder)
    └── _archived/
        └── <slug>/                 # closed matters — readable but not active
```

Slugs are lowercase with hyphens. Examples: `acme-msa-2026`, `zenith-renewal`, `vendor-xyz-nda`.
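
One way to check that rule, as a minimal sketch. It assumes digits are allowed (as in `acme-msa-2026`) and that hyphens only appear singly between words; `is_valid_slug` is a hypothetical name.

```python
import re

# Assumption: lowercase letters and digits, joined by single hyphens.
SLUG_PATTERN = re.compile(r"[a-z0-9]+(?:-[a-z0-9]+)*")


def is_valid_slug(slug: str) -> bool:
    """Hypothetical helper: True if the whole string matches the slug pattern."""
    return SLUG_PATTERN.fullmatch(slug) is not None


print(is_valid_slug("acme-msa-2026"))  # True
print(is_valid_slug("_archived"))      # False
```

Because the slug becomes a folder name, this pattern also rejects `_archived` and path fragments such as `../x`.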

## Active matter is in the practice CLAUDE.md

The `Active matter:` line under `## Matter workspaces` in the practice-level CLAUDE.md is the single source of truth. Switching a matter edits that line. No separate state file.
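
A minimal sketch of reading that line, which is `Active matter: <slug>` for an active matter and has the value `none — practice-level context only` when detached. The function name is hypothetical.

```python
from typing import Optional

PREFIX = "Active matter:"


def read_active_matter(claude_md: str) -> Optional[str]:
    """Hypothetical helper: return the active slug, or None when detached."""
    in_section = False
    for line in claude_md.splitlines():
        if line.startswith("## "):
            # Only the line under "## Matter workspaces" counts.
            in_section = line.strip() == "## Matter workspaces"
        elif in_section and line.startswith(PREFIX):
            words = line[len(PREFIX):].split()
            # The detached value starts with the word "none".
            if words[0] == "none":
                return None
            return words[0]
    raise ValueError("no 'Active matter:' line under '## Matter workspaces'")
```

Under this reading, a matter whose slug is literally `none` would look detached, so that slug is best avoided.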

## Subcommand logic

### `new <slug>`

1. Confirm that neither `matters/<slug>/` nor `matters/_archived/<slug>/` exists. If either does, ask the user to pick a different slug.
2. Run the intake interview:
   - **Client** (the party we represent, or the internal business unit if in-house)
   - **Counterparty** (the other side — may be multiple)
   - **Matter type** (read the plugin's practice profile for typical categories; for product-legal: launch | feature review | marketing claim review | risk deep dive | product area (standing) | other)
   - **Confidentiality level** (standard | heightened | clean-team — heightened prompts extra care in cross-matter settings)
   - **Key facts** (2–5 sentences: what this matter is about, who the stakeholders are, what's at stake)
   - **Matter-specific overrides to the practice playbook** (e.g., "client requires a 24-month limitation of liability (LoL) cap, not 12", "counterparty is a strategic partner, so use a relationship-preserving tone")
   - **Related matters** (slugs of any connected matters)
3. Write `matters/<slug>/matter.md` using the template below.
4. Seed `matters/<slug>/history.md` with a single "Opened" entry.
5. Create an empty `matters/<slug>/notes.md`.
6. Do **not** auto-switch to the new matter. Ask: "Want to switch to `<slug>` now? (`/product-legal:matter-workspace switch <slug>`)"
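
The file operations in these steps might look like this. It is a minimal sketch, assuming the intake interview has already produced the filled-in `matter.md` text and a title; `create_matter` and its parameters are hypothetical.

```python
from datetime import date
from pathlib import Path


def create_matter(
    matters_dir: Path, slug: str, title: str, matter_md: str, today: date
) -> Path:
    """Hypothetical helper: create the matter folder without switching to it."""
    folder = matters_dir / slug
    # Refuse a slug that is taken by an active or an archived matter.
    if folder.exists() or (matters_dir / "_archived" / slug).exists():
        raise FileExistsError(f"slug already in use: {slug}")

    folder.mkdir(parents=True)
    # Assumption: matter_md is the template already filled in from the intake.
    (folder / "matter.md").write_text(matter_md, encoding="utf-8")
    # Seed the log with one entry; \u2014 is the dash used in the seed heading.
    history = (
        f"# History: {title}\n\n"
        "Append-only event log. Most recent at top.\n\n---\n\n"
        f"## {today.isoformat()} \u2014 Matter opened\n\n"
        f"Intake completed. Slug: `{slug}`. Status: active.\n"
    )
    (folder / "history.md").write_text(history, encoding="utf-8")
    (folder / "notes.md").write_text("", encoding="utf-8")
    return folder
```

The function never touches CLAUDE.md, so creating a matter cannot change which one is active.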

### `list`

Enumerate `matters/*/matter.md`. Read each file's front-matter or first few lines to extract status. Print a table:

| Slug | Client | Matter type | Status | Opened | Active |
|---|---|---|---|---|---|

Mark the active matter with `*`. List any matters in `_archived/*` under a separate "Archived" heading.
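
A minimal sketch of building the table, assuming each `matter.md` follows this skill's template (bold `**Field:**` lines, and the type on the first non-blank line under `## Matter type`). Both helper names are hypothetical.

```python
import re
from pathlib import Path
from typing import Optional


def field(text: str, name: str) -> str:
    """Hypothetical helper: value of a '**Name:** value' line, or '' if absent."""
    match = re.search(rf"^\*\*{re.escape(name)}:\*\*[ \t]*(.*)$", text, re.M)
    return match.group(1).strip() if match else ""


def matter_table(folder: Path, active: Optional[str]) -> str:
    """Hypothetical helper: Markdown table of the matters directly inside folder."""
    rows = [
        "| Slug | Client | Matter type | Status | Opened | Active |",
        "|---|---|---|---|---|---|",
    ]
    # One level deep only, so _archived/<slug>/matter.md is not matched here.
    for path in sorted(folder.glob("*/matter.md")):
        text = path.read_text(encoding="utf-8")
        slug = path.parent.name
        # Assumption: the type is the first non-blank, non-heading line in its section.
        kind = re.search(r"^## Matter type[ \t]*\n\s*(?!#)(\S.*)$", text, re.M)
        cells = [
            slug,
            field(text, "Client"),
            kind.group(1).strip() if kind else "",
            field(text, "Status"),
            field(text, "Opened"),
            "*" if slug == active else "",
        ]
        # Escape pipes so a cell value cannot split the row.
        rows.append("| " + " | ".join(c.replace("|", "\\|") for c in cells) + " |")
    return "\n".join(rows)
```

Calling the same function on `matters/_archived` with `active=None` produces the "Archived" table.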

### `switch <slug>`

1. Confirm `matters/<slug>/matter.md` exists. If not, offer `/product-legal:matter-workspace new <slug>`.
2. Edit the `Active matter:` line in the practice-level CLAUDE.md to `Active matter: <slug>`.
3. Show the user a summary of `matter.md` so they can confirm they're on the right matter.
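
These steps can be sketched as a single-line rewrite. The sketch assumes the user has already confirmed the change and that `Active matter:` starts exactly one line in CLAUDE.md; `switch_matter` is a hypothetical name.

```python
import re
from pathlib import Path


def switch_matter(config_dir: Path, slug: str) -> str:
    """Hypothetical helper: set the active matter and return its matter.md text."""
    matter_md = config_dir / "matters" / slug / "matter.md"
    if not matter_md.is_file():
        raise FileNotFoundError(f"no such matter: {slug}")

    claude_md = config_dir / "CLAUDE.md"
    text = claude_md.read_text(encoding="utf-8")
    # A function replacement keeps the slug from being parsed for escapes.
    updated, count = re.subn(
        r"^Active matter:.*$", lambda _: f"Active matter: {slug}", text, flags=re.M
    )
    # Assumption: exactly one such line exists; write nothing otherwise.
    if count != 1:
        raise ValueError(f"expected one 'Active matter:' line, found {count}")
    claude_md.write_text(updated, encoding="utf-8")
    return matter_md.read_text(encoding="utf-8")
```

An archived slug fails the existence check, so a closed matter cannot become active this way.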

### `close <slug>`

1. Confirm `matters/<slug>/` exists.
2. Add a "Closed" entry with today's date to `matters/<slug>/history.md`, above the existing entries (the log is most recent first).
3. Move `matters/<slug>/` → `matters/_archived/<slug>/`.
4. If the closed matter was the active matter, set `Active matter:` to `none — practice-level context only`.
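
A minimal sketch of these four steps, assuming `history.md` keeps the `---` rule from its seed and that "Most recent at top" means new entries go directly below that rule. The "Matter closed" heading and the `close_matter` name are hypothetical.

```python
import re
from datetime import date
from pathlib import Path

# \u2014 is the dash in the detached value.
DETACHED = "Active matter: none \u2014 practice-level context only"


def close_matter(config_dir: Path, slug: str, today: date) -> Path:
    """Hypothetical helper: log the close, archive the folder, detach if active."""
    source = config_dir / "matters" / slug
    target = config_dir / "matters" / "_archived" / slug
    if not source.is_dir():
        raise FileNotFoundError(f"no such matter: {slug}")
    if target.exists():
        raise FileExistsError(f"already archived: {slug}")

    history_md = source / "history.md"
    head, rule, entries = history_md.read_text(encoding="utf-8").partition("\n---\n")
    if not rule:
        raise ValueError("history.md has no '---' rule")
    # Assumption: heading wording mirrors the "Matter opened" seed entry.
    closed = f"\n## {today.isoformat()} \u2014 Matter closed\n"
    history_md.write_text(head + rule + closed + entries, encoding="utf-8")

    # Move, never delete.
    target.parent.mkdir(exist_ok=True)
    source.rename(target)

    # Rewrites the line only when it names the matter that was just closed.
    claude_md = config_dir / "CLAUDE.md"
    pattern = rf"^Active matter: {re.escape(slug)}[ \t]*$"
    text = claude_md.read_text(encoding="utf-8")
    claude_md.write_text(
        re.sub(pattern, lambda _: DETACHED, text, flags=re.M), encoding="utf-8"
    )
    return target
```

The steps do not mention the `Status:` field in `matter.md`, so the sketch leaves it unchanged.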

### `none`

Set `Active matter:` in the practice-level CLAUDE.md to `none — practice-level context only`. Confirm with the user.

## `matter.md` template

```markdown
[WORK-PRODUCT HEADER — per plugin config ## Outputs — differs by role; see `## Who's using this` in the practice-level CLAUDE.md]

# Matter: [Client] — [short description]

**Slug:** [slug]
**Opened:** [YYYY-MM-DD]
**Status:** active
**Confidentiality:** [standard / heightened / clean-team]

---

## Parties

**Client:** [name]
**Counterparty:** [name(s)]

## Matter type

[vendor MSA | customer agreement | NDA | SaaS subscription | amendment | renewal | other — with one-line rationale]

## Key facts

[2–5 sentences. What this matter is about. Who the stakeholders are. What's at stake. What makes it different from the default playbook.]

## Matter-specific overrides

*Any deviation from the practice-level playbook that applies to this matter and only this matter.*

- [e.g., "LoL cap: client requires 24 months, not house standard 12."]
- [e.g., "Tone: relationship-preserving — counterparty is a strategic partner."]
- [e.g., "Governing law: must be English law, not Delaware."]

## Related matters

- [slug — one line why related]

## Notes on confidentiality

[If heightened or clean-team, describe why. Who may see matter files. Whether cross-matter context is permissible even if globally on.]
```

## `history.md` seed

```markdown
# History: [Client] — [short description]

Append-only event log. Most recent at top.

---

## [YYYY-MM-DD] — Matter opened

Intake completed. Slug: `[slug]`. Status: active.
[Any initial context worth preserving beyond matter.md — e.g., "Opened in response to inbound MSA draft from [counterparty]."]
```

## Cross-matter context

The practice-level CLAUDE.md has a `Cross-matter context:` flag. When it's `off` (the default), a skill working in matter A **never reads** files in `matters/B/` for any other `B`. Period. This is the confidentiality guarantee the setting exists to provide.

When it's `on`, a skill still loads only the active matter by default. It may read files across matter folders only when the user explicitly asks it to (e.g., "compare our position on liability caps across the last five vendor matters").
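
The rule reduces to a small guard. This is a minimal sketch, assuming archived folders count as other matters and that files outside `matters/` are not governed by this flag; `may_read` and its parameters are hypothetical.

```python
from pathlib import Path
from typing import Optional


def may_read(
    path: Path,
    matters_dir: Path,
    active_slug: Optional[str],
    cross_matter_on: bool,
    user_asked: bool,
) -> bool:
    """Hypothetical helper: apply the cross-matter rule to one file path."""
    try:
        # resolve() collapses "..", so matters/A/../B/x is treated as matter B.
        relative = path.resolve().relative_to(matters_dir.resolve())
    except ValueError:
        # Assumption: files outside matters/ are out of scope for this flag.
        return True
    if relative.parts and relative.parts[0] == active_slug:
        return True
    # Any other folder, including _archived/, needs both the flag and the request.
    return cross_matter_on and user_asked
```

A matter's `## Notes on confidentiality` section can be stricter than the global flag; the sketch does not model that.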

## What this skill does not do

- **Run a conflicts check.** Conflicts are the practitioner's/firm's job; the intake captures what the user declares.
- **Enforce retention.** Closing archives a matter; it does not delete. Retention policy is out of scope.
- **Auto-route outputs.** The substantive skill decides where to write; this skill tells it *which folder* is active, not what to put in it.
- **Decide whether cross-matter is appropriate.** It reads the flag and obeys.
